# Set up browser use for Team and Enterprise plans
Source: https://claude.com/docs/cowork/browser-setup

Choose which browsers Claude can use in your organization, control cookie import, and manage which sites are allowed.

You control how Claude browses the web in your organization. You can turn on the browser built into the desktop app, the Claude in Chrome extension, or both.

## Availability

Browser controls are available on [Team and Enterprise plans](https://claude.com/pricing). The built-in browser works in [Claude Desktop](https://claude.com/download) on macOS, Windows, and Linux (beta). When the desktop app is online, the built-in browser is also available on web and mobile.

If your organization has **Chat and Cowork unified** turned on, check the setup article for your plan too: [Team](https://support.claude.com/en/articles/18342806) or [Enterprise](https://support.claude.com/en/articles/17444462).

## Compare the two browsers

| | Built-in browser | Claude in Chrome |
| - | - | - |
| **Where Claude works** | The side panel of the desktop app | The page users already have open in Chrome |
| **Accounts** | Accounts users sign in to in the built-in browser, or import | Accounts users are already signed in to in Chrome |
| **Setup** | Nothing to install, but the desktop app needs to be open and online | Deploy or install the extension |

The built-in browser is separate from users' own browsers, so Claude doesn't see logins from those browsers there unless users choose to import them.

With either browser, web tasks consume more usage than regular chats.

## Approvals and safety

Both browsers run the same safety layers:

* In Manual mode, Claude asks before acting on a site for the first time, unless the user has already allowed that site.
* In Auto mode, automated safety checks run before most actions.
* Some high-risk sites are blocked.

Those automated checks can see the latest screenshot, and Anthropic can keep a copy of that screenshot in its record of the check. Both browsers are also designed to hide some sensitive information users enter, such as passwords and credit card details, but detection won't catch everything. Check [Use the built-in browser](/docs/cowork/built-in-browser) and [Use Claude in Chrome safely](https://support.claude.com/en/articles/12902428) for details.

> [!NOTE]
>
> **Legacy:** For users whose message box shows **Chat** and **Cowork**, Manual is **Manually approve** and Auto is **Automatically approve**.

To stop users from choosing **Skip all approvals** for scheduled tasks and the built-in browser, go to [**Organization settings > Capabilities**](https://claude.ai/admin-settings/capabilities) and turn off the **Allow "Skip all approvals" mode** setting.
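
The safety layers in this section can be sketched as a small decision function. This is an illustrative model, not product code: the names `Mode` and `next_step` and the sites are placeholders, and **Skip all approvals** isn't modeled.

```python
from enum import Enum


class Mode(Enum):
    MANUAL = "manual"
    AUTO = "auto"


def next_step(mode: Mode, site: str, allowed: set[str], high_risk: set[str]) -> str:
    """Hypothetical model of what happens before Claude acts on a site."""
    # Some high-risk sites are blocked.
    if site in high_risk:
        return "blocked"
    if mode is Mode.MANUAL:
        # Manual asks unless the user has already allowed the site.
        return "proceed" if site in allowed else "ask user"
    # Simplification: Auto runs checks before most actions, not every one.
    return "run safety check"


print(next_step(Mode.MANUAL, "new.example", {"wiki.example"}, set()))  # ask user
```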

## Turn the built-in browser on or off

First, check whether the built-in browser is already on for your plan:

* **Team plans:** On by default.
* **Enterprise plans:** On by default unless you've turned it off.
  * In organizations that have enabled HIPAA, the built-in browser stays off until an owner turns it on in [**Organization settings > Capabilities**](https://claude.ai/admin-settings/capabilities). Check [Unified Claude coverage for HIPAA customers](https://support.claude.com/en/articles/17318731) to see if your configuration includes it.

To change the setting for your organization:

1. Sign in to Claude as an Owner or Primary Owner.
2. Go to [**Organization settings > Capabilities**](https://claude.ai/admin-settings/capabilities).
3. Find **Built-in browser** and turn it on or off.

If you turn the built-in browser off, neither your users nor Claude can open it, and on the latest desktop app, the browser in Claude Code opens only local development servers. Claude in Chrome isn't affected.
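
Here's a minimal sketch of the default and its effects. The function names and returned labels are hypothetical and only restate the rules in this section.

```python
from typing import Optional


def built_in_browser_on(hipaa: bool, owner_choice: Optional[bool]) -> bool:
    """Hypothetical helper. owner_choice is None if no one has changed the setting."""
    if owner_choice is not None:
        return owner_choice  # An owner turned the setting on or off.
    return not hipaa  # On by default, except where HIPAA is enabled.


def browser_access(built_in_on: bool, chrome_on: bool) -> dict[str, str]:
    """Hypothetical summary of each surface, assuming the latest desktop app."""
    return {
        "built_in": "on" if built_in_on else "off",
        # Turning the built-in browser off doesn't affect Claude in Chrome.
        "chrome": "on" if chrome_on else "off",
        # Site permissions and Claude Code managed settings aren't modeled.
        "claude_code": "on" if built_in_on else "local development servers only",
    }


print(built_in_browser_on(hipaa=True, owner_choice=None))  # False
```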

> [!NOTE]
>
> On Enterprise plans, users aren't notified automatically when you turn the built-in browser on, so let them know through your internal channels.

Two Claude Code managed settings can also restrict or turn off the built-in browser. Check [how they apply to Cowork and chat](https://code.claude.com/docs/en/desktop#external-browsing-settings-also-apply-to-cowork-and-chat).

## Allow or block cookie import

Users can import cookies and site data from another browser on their computer, so sites open already signed in. Cookie import is on by default on Team and Enterprise plans. In organizations that have enabled HIPAA, it stays off until an owner turns it on.

To allow or block cookie import:

1. Go to [**Organization settings > Capabilities**](https://claude.ai/admin-settings/capabilities).
2. Under **Built-in browser**, turn **Import cookies from other browsers** on or off. This setting appears only while **Built-in browser** is on.

When cookie import is off, users don't see any option to import cookies, and the desktop app refuses import attempts. Users can still sign in to sites directly. Cookies and site data imported earlier stay until they expire or the user clears their browsing data. A change can take up to an hour to reach a desktop app that's already running.
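
If you're planning a rollout, this sketch shows the one-hour delay. The helper name and the timestamp are hypothetical.

```python
from datetime import datetime, timedelta

MAX_DELAY = timedelta(hours=1)  # Longest stated delay for a running desktop app.


def applied_by(changed_at: datetime) -> datetime:
    """Latest time a running desktop app should pick up the change."""
    return changed_at + MAX_DELAY


# Placeholder timestamp for illustration.
print(applied_by(datetime(2030, 1, 1, 9, 30)))  # 2030-01-01 10:30:00
```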

If your organization has the Compliance API turned on, changes to this setting are recorded there as `built_in_browser_data_import_enabled`. They don't appear as their own event in the audit log export.

## Turn Claude in Chrome on or off

Claude in Chrome is on by default on Team plans. On Enterprise plans, it turns on by default unless you've already disabled it. In organizations that have enabled HIPAA, the Claude in Chrome extension stays off until an Owner or Primary Owner turns it on in **Organization settings**.

To change the setting for your organization:

1. Open the [Claude in Chrome settings](https://claude.ai/admin-settings/browser-extension). Depending on your layout, you'll land on **Organization settings > Claude in Chrome**, or on **Browser access** in **Organization settings > Capabilities**.
2. Turn Claude in Chrome on or off.

Your site allowlist and blocklist apply to both the extension and the built-in browser, including the browser in Claude Code. To edit them, select **Manage site permissions** under **Browser access**. If you don't see **Browser access**, the lists are in **Organization settings > Claude in Chrome**, under **Site permissions**. Check [Claude in Chrome admin controls](https://support.claude.com/en/articles/13065128) for setup, deployment, and pilot guidance.

> [!TIP]
>
> **Best practice:** For organizations handling sensitive data, we recommend a restrictive allowlist.

## Secure sign-in form

In the built-in browser and Claude in Chrome, Claude may ask users to enter their sign-in details in a secure sign-in form, including in scheduled tasks and on single sign-on pages. The form is designed to keep passwords out of the conversation with Claude, but it doesn't remove every risk. The form has no setting of its own: if you turn a browser off, Claude can't request the form for that browser. For tasks started on claude.ai or in the Claude app, the form needs Claude Desktop on macOS or Windows.

The secure sign-in form and [sign-in codes](/docs/cowork/built-in-browser#sign-in-codes) aren't available in some organizations, including those that have enabled HIPAA, zero data retention, or customer-managed encryption keys.
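
These conditions can be combined into a quick troubleshooting check. This is a rough sketch with hypothetical names. Because the list of excluded organizations isn't exhaustive, `True` only means the conditions named in this section don't rule the form out.

```python
from dataclasses import dataclass
from typing import Optional


@dataclass(frozen=True)
class Org:
    """Hypothetical record of the organization settings that exclude the form."""
    hipaa: bool = False
    zero_data_retention: bool = False
    customer_managed_keys: bool = False


def form_not_ruled_out(
    org: Org, browser_on: bool, needs_desktop: bool, desktop_os: Optional[str]
) -> bool:
    """needs_desktop is True for tasks started on claude.ai or in the Claude app."""
    if org.hipaa or org.zero_data_retention or org.customer_managed_keys:
        return False
    if not browser_on:
        return False  # The form follows the browser's setting.
    if needs_desktop:
        return desktop_os in {"macos", "windows"}
    return True


print(form_not_ruled_out(Org(), True, True, "linux"))  # False
```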

## Allow or block finding sign-in codes

Users can have Claude find a one-time sign-in code in their connected apps, such as email, and offer it for them to approve. A code that Claude finds stays in the chat and in any compliance logs. This feature [isn't available in some organizations](#secure-sign-in-form).

* **Team plans:** On by default.
* **Enterprise plans:** Off by default. On January 19, 2027, it turns on by default where it's available, unless an owner has chosen to keep it off.

To choose whether Claude can find sign-in codes, go to [**Organization settings > Capabilities**](https://claude.ai/admin-settings/capabilities) and turn **One-time sign-in codes** on or off. The setting applies to everyone in your organization and also covers [passcodes](/docs/cowork/built-in-browser#pins-security-answers-api-keys-and-passcodes). When it's off, users can still type a sign-in code themselves, but Claude can't find a passcode for them to approve. A change can take up to an hour to reach a desktop app that's already running.

On Enterprise plans, to keep the setting off when the default changes on January 19, 2027, go to [**Organization settings > Capabilities**](https://claude.ai/admin-settings/capabilities) before January 18, 2027. Under **One-time sign-in codes**, click **Keep disabled**, even though the setting already shows as off.
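
The two dates are easy to mix up, so here's a minimal sketch of how they interact. The function names are hypothetical, time zones are ignored, and it models only the default, assuming no one has turned the setting on or off directly.

```python
from datetime import date

DEFAULT_CHANGES = date(2027, 1, 19)  # Enterprise default turns on.
KEEP_DISABLED_BEFORE = date(2027, 1, 18)  # Click Keep disabled before this date.


def kept_disabled_in_time(clicked_on: date) -> bool:
    # Assumption: "before January 18" excludes January 18 itself.
    return clicked_on < KEEP_DISABLED_BEFORE


def codes_on_by_default(plan: str, today: date, available: bool, kept_off: bool) -> bool:
    """Hypothetical default. plan is "team" or "enterprise"."""
    if not available:
        return False
    if plan == "team":
        return True
    return today >= DEFAULT_CHANGES and not kept_off


print(codes_on_by_default("enterprise", date(2027, 1, 19), True, False))  # True
```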

## Allow or block CAPTCHA attempts

The **CAPTCHAs and other human checks** setting lets users select **Let Claude try** when a site shows a CAPTCHA, for example in the built-in browser or Claude in Chrome. The setting is off by default on Team and Enterprise plans, and isn't available to organizations that have enabled HIPAA. While it's off, users can still complete a check themselves.

To turn it on, sign in as an Owner or Primary Owner, go to [**Organization settings > Capabilities**](https://claude.ai/admin-settings/capabilities), and turn on **CAPTCHAs and other human checks**. If a list of roles opens, review the selected roles, then click **Turn on**. On Enterprise plans, users with custom roles also need the capability of the same name.
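
If a user doesn't see **Let Claude try**, the conditions to check can be sketched like this. The function and parameter names are hypothetical, and the sketch assumes no conditions apply beyond the ones in this section.

```python
def can_let_claude_try(
    plan: str,
    hipaa: bool,
    setting_on: bool,
    custom_role: bool = False,
    role_has_capability: bool = False,
) -> bool:
    """Hypothetical check for whether a user can select Let Claude try."""
    if hipaa or not setting_on:
        return False  # The user can still complete the check themselves.
    if plan == "enterprise" and custom_role:
        return role_has_capability  # Custom roles also need the capability.
    return True


print(can_let_claude_try("enterprise", False, True, custom_role=True))  # False
```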

## Help users choose a browser

If you turn on both browsers, each user can choose which one Claude opens first. Users who already use Claude in Chrome keep it as their default, and everyone else starts with the built-in browser. To help your users change the default, share these steps:

1. Go to **Settings > Capabilities** and find **Where Claude works**. If you don't see that section, go to **Settings > General** and find **Tasks**.
2. Under **Preferred browser**, choose **Built-in browser** or **Chrome (Claude in Chrome)**.

> [!NOTE]
>
> **Legacy:** If the message box shows **Chat** and **Cowork**, find **Preferred browser** in **Settings > Cowork**.

If a user's preferred browser isn't available, Claude continues with the other one. If the user asked for a browser by name and it isn't available, Claude asks before switching.
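
The default and fallback rules can be sketched as follows. This is an illustration with hypothetical names, and the case where neither browser is available isn't modeled.

```python
from typing import Optional

BUILT_IN, CHROME = "built-in", "chrome"


def initial_preference(already_uses_chrome: bool) -> str:
    """Existing Claude in Chrome users keep it. Everyone else starts built-in."""
    return CHROME if already_uses_chrome else BUILT_IN


def choose_browser(
    preferred: str, available: set[str], requested: Optional[str] = None
) -> str:
    """Hypothetical selection. requested is a browser the user asked for by name."""
    wanted = requested or preferred
    if wanted in available:
        return wanted
    other = CHROME if wanted == BUILT_IN else BUILT_IN
    # Switch without asking only when the user didn't name a browser.
    return "ask before switching" if requested else other


print(choose_browser(BUILT_IN, {CHROME}))  # chrome
print(choose_browser(CHROME, {CHROME}, requested=BUILT_IN))  # ask before switching
```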

Users can also start browser tasks from the web or their phone. Check [Use the built-in browser](/docs/cowork/built-in-browser) for what needs to be open on their computer.