# Get started with Cowork (Legacy)
Source: https://claude.com/docs/cowork/get-started-legacy

Start a Cowork session where Chat and Cowork are separate options, choose an approval mode, work in a local folder, and set standing instructions.

In a Cowork session, you describe an outcome and Claude works through the steps to reach it, such as reading files, using your connectors, and creating documents. Start your first session on claude.ai or in Claude Desktop, then choose when Claude asks for your approval.

> [!NOTE]
>
> This page is for accounts where the message box shows **Chat** and **Cowork** as separate options. If yours doesn't, check [Claude Cowork and chat in one conversation](/docs/cowork/overview) for how to start.

These topics are covered on other pages:

* **What Cowork can do**: check the [Cowork overview](/docs/cowork/overview)
* **Managing Cowork for an organization**: check [Manage Cowork on Team and Enterprise plans (Legacy)](/docs/cowork/team-enterprise-legacy) and [Monitoring](/docs/cowork/monitoring)
* **Using Cowork on your phone or across devices**: check [Use Cowork on web, desktop, and mobile](/docs/cowork/surfaces)

## Start a Cowork session

You start a Cowork session from the same message box as a chat.

1. **Open Claude.** Go to [claude.ai/new](https://claude.ai/new) or open Claude Desktop.
2. **Select Cowork.** In the message box, select **Cowork**.
3. **Describe the outcome.** Enter what you want done in everyday language.
4. **Send the message.** The session starts.

Check [Cowork is missing from the message box](#cowork-is-missing-from-the-message-box) if you don't see the option.

Choose an [approval mode](#choose-when-claude-asks-for-approval) to set when Claude asks before it acts.

## Choose when Claude asks for approval

The approval mode controls when Claude asks you before taking an action, such as using a connector. Select a mode from the picker below the message box. Hover over a mode to see the menu's description of it.

| Mode in the menu | Label on the picker | What the menu says |
| - | - | - |
| **Manually approve** | **Manual** | Claude asks before using new tools or opening new sites. |
| **Automatically approve** | **Auto** | Claude runs on its own and pauses to ask if anything looks unsafe. |
| **Skip all approvals** | **Skip** | Claude never pauses, even for unsafe actions. |

Conditions such as these change which modes you can pick:

* **Team and Enterprise plans**: an admin decides which modes members get. **Automatically approve** appears unless it's off for your organization, and **Skip all approvals** appears after an admin allows it. If neither is available, the picker doesn't appear.
* **Model**: a mode you can't use with the selected model is grayed out.
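
The sketch below restates these two conditions for a Team or Enterprise member, to show how they combine. It's a reading of this page, not Claude's own logic. The function and parameter names are hypothetical, and it assumes **Manual** is listed whenever the picker appears.

```python
from typing import Optional


def picker_options(
    auto_off_for_org: bool,
    skip_allowed_by_admin: bool,
    unsupported_by_model: frozenset = frozenset(),
) -> Optional[dict]:
    """Hypothetical model of the picker: label -> selectable, or None if hidden."""
    # Assumption: Manual is always listed when the picker is shown.
    modes = ["Manual"]
    if not auto_off_for_org:
        modes.append("Auto")  # Appears unless the organization turned it off.
    if skip_allowed_by_admin:
        modes.append("Skip")  # Appears only after an admin allows it.

    # With neither Auto nor Skip available, the picker doesn't appear.
    if modes == ["Manual"]:
        return None

    # A mode the selected model can't use stays listed but is grayed out (False).
    return {mode: mode not in unsupported_by_model for mode in modes}


print(picker_options(False, False))  # {'Manual': True, 'Auto': True}
print(picker_options(True, False))  # None
```

In this reading, admin settings decide which modes are listed, and the selected model only decides which listed modes you can click.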

**Automatically approve** and **Skip all approvals** also apply to your connectors. In **Skip all approvals**, tools set to **Needs approval** run without asking you. [Set tool permissions](/docs/connectors/getting-started#manage-or-disconnect-a-connector) to choose what Claude can use in each connector.

> [!NOTE]
>
> **Skip all approvals** can put your data at risk. Check [Use Cowork safely](/docs/cowork/safety) before you select it.

## Work in a folder on your computer

You need Claude Desktop to work in a folder on your computer.

1. **Select Cowork.** In Claude Desktop, select **Cowork** in the message box.
2. **Open the picker.** Click **Project or folder** below the message box.
3. **Choose the folder.** Select a folder from the list, or click **Add folder** at the end of the menu to browse for one.

On claude.ai, the picker reads **Project** and lists your projects.

Claude can ask to permanently delete files in the folder. If you click **Allow**, the permission covers the whole folder for the rest of the session, including files other than the one Claude names. Deleted files can't be restored.
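
Because the permission covers the whole folder, you may want a copy stored somewhere else before you click **Allow**. Here is a minimal sketch that you run yourself, outside Cowork. The `back_up_folder` helper is hypothetical and uses only the Python standard library.

```python
import shutil
from datetime import datetime
from pathlib import Path


def back_up_folder(folder: Path, backup_root: Path) -> Path:
    """Hypothetical helper: copy `folder` into a timestamped directory under `backup_root`."""
    folder = folder.expanduser().resolve()
    backup_root = backup_root.expanduser().resolve()

    # A backup inside the working folder would fall under the same delete permission.
    if backup_root == folder or folder in backup_root.parents:
        raise ValueError("Keep the backup outside the folder Claude works in.")

    stamp = datetime.now().strftime("%Y%m%d-%H%M%S")
    destination = backup_root / f"{folder.name}-{stamp}"

    # copytree creates the destination and fails if it already exists.
    shutil.copytree(folder, destination)
    return destination
```

For example, `back_up_folder(Path("~/reports"), Path("~/backups"))` copies a hypothetical `reports` folder into a new directory under `backups`.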

## Give Claude standing instructions

Standing instructions save you from repeating your preferences, conventions, or background in every session. You can set them for your whole account or for one folder.

### Instructions for every session

Global instructions apply to all Cowork sessions. To set them:

1. Go to [**Settings > Cowork**](https://claude.ai/settings/cowork).
2. Click **Edit** next to **Global instructions**.
3. Type your instructions and click **Save**.

### Instructions for one folder

To set instructions for a folder you've selected in a session, add a file named `CLAUDE.md` to it and describe how you want Claude to work there. You can create and edit the file yourself or ask Claude to. When Claude reads or changes the file, the session lists it as **Folder instructions**.
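
If you create the file yourself, any text editor works. The sketch below does the same thing in Python and shows what such instructions might look like. Only the file name `CLAUDE.md` comes from this page; the helper, the sample instructions, and the subfolder names in them are hypothetical.

```python
from pathlib import Path

# Hypothetical sample content: replace it with your own conventions.
SAMPLE_INSTRUCTIONS = """\
# How to work in this folder

- Treat files in `source/` as read-only.
- Save new documents in `drafts/`.
- Ask before deleting or renaming any file.
"""


def add_folder_instructions(folder: Path, text: str = SAMPLE_INSTRUCTIONS) -> bool:
    """Hypothetical helper: create CLAUDE.md in `folder`; return False if it already exists."""
    path = folder.expanduser() / "CLAUDE.md"
    try:
        # Mode "x" creates the file and fails instead of overwriting an existing one.
        with path.open("x", encoding="utf-8") as file:
            file.write(text)
    except FileExistsError:
        return False
    return True
```

The helper refuses to overwrite an existing `CLAUDE.md`, so instructions that you or Claude already wrote stay intact.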

## Delete a task

You can delete a Cowork task at any time. Click **⋮** next to the task and select **Delete**, or select tasks in your **Tasks** list and click the trash icon. The task is removed from your task history immediately and deleted from our backend storage systems within 30 days, in accordance with our [data retention periods](https://privacy.claude.com/en/articles/7996866-how-long-do-you-store-my-organization-s-data).

## Troubleshooting

### Cowork is missing from the message box

The **Chat** and **Cowork** options are hidden in cases such as these:

* **Chat and Cowork are combined for your account**: describe the task in any new conversation, without selecting anything first. Check [Claude Cowork and chat in one conversation](/docs/cowork/overview) for what changed.
* **Incognito is on**: Cowork isn't available in an incognito chat. Turn off incognito to bring the options back.
* **Your organization has turned off Cowork**: if **Settings > Cowork** in Claude Desktop shows "Cowork isn't enabled for your organization", ask an admin to turn it on.
* **Cowork in the cloud is off for you**: on Team and Enterprise plans, Cowork on the web and mobile needs **Cowork in the cloud**, which is off by default on Enterprise plans. Check [Turn cloud sessions on or off](/docs/cowork/team-enterprise-legacy#turn-cloud-sessions-on-or-off) for who gets it.

If selecting **Cowork** asks you to upgrade, your plan doesn't include it.
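
More than one of these cases can apply at once. The sketch below turns the four listed cases into a checklist, for example for a help desk script. The function and its parameters are hypothetical, and it doesn't cover causes this page doesn't list.

```python
def missing_cowork_steps(
    combined_with_chat: bool,
    incognito: bool,
    disabled_by_org: bool,
    team_or_enterprise: bool,
    on_web_or_mobile: bool,
    cloud_enabled: bool,
) -> list:
    """Hypothetical checklist: return a next step for each listed case that applies."""
    steps = []
    if combined_with_chat:
        steps.append("Describe the task in any new conversation.")
    if incognito:
        steps.append("Turn off incognito.")
    if disabled_by_org:
        steps.append("Ask an admin to turn on Cowork.")
    # Cowork in the cloud matters on Team and Enterprise plans, on web and mobile.
    if team_or_enterprise and on_web_or_mobile and not cloud_enabled:
        steps.append("Check who gets Cowork in the cloud.")
    return steps


# An Enterprise member on the web, with Cowork in the cloud left at its default (off).
print(missing_cowork_steps(False, False, False, True, True, False))
# ['Check who gets Cowork in the cloud.']
```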

### Setting up Claude's workspace...

This message means Claude Desktop is downloading the workspace it uses to run tasks on your computer.

### Claude stopped working on my task

Local sessions need Claude Desktop to stay open for the whole task. If the app closed or your computer went to sleep, the session may have ended. Sessions in the cloud keep running in the background, so you can open the session from any device to check its progress.

### I'm hitting usage limits quickly

Multi-step tasks consume more of your usage limit than quick questions. Group related work into one task, start a new conversation for unrelated work, and review your usage in [**Settings > Usage**](https://claude.ai/settings/usage). Check [Usage limit best practices](https://support.claude.com/en/articles/9797557-usage-limit-best-practices) for more ways to use less.

### Files aren't appearing where expected

Check that you've given Claude access to the files and folders the task needs. Then look in the output location Claude named when it finished the task.
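
If the task ran in a folder on your computer, listing recently changed files may show where the output landed. Here is a minimal sketch, assuming the files were saved somewhere under that folder. The `recently_modified` helper and its 60-minute default are hypothetical.

```python
import time
from pathlib import Path


def recently_modified(folder: Path, minutes: float = 60) -> list:
    """Hypothetical helper: files under `folder` changed in the last `minutes`, newest first."""
    cutoff = time.time() - minutes * 60

    # rglob("*") walks every subfolder; keep only files modified after the cutoff.
    files = [
        path
        for path in folder.expanduser().rglob("*")
        if path.is_file() and path.stat().st_mtime >= cutoff
    ]
    return sorted(files, key=lambda path: path.stat().st_mtime, reverse=True)
```

For example, `recently_modified(Path("~/reports"), minutes=30)` lists files changed in the last half hour in a hypothetical `reports` folder.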

## Next steps

* [Organize work with projects](/docs/cowork/guide/projects) to keep folders, instructions, and memory together for recurring work
* [Install plugins](/docs/cowork/guide/plugins) to add skills and connectors for your role
* [Schedule recurring tasks](/docs/cowork/scheduled-tasks) to run a task at regular intervals