# Set up Cowork (local mode) for a HIPAA-ready organization
Source: https://claude.com/docs/cowork/hipaa-setup

Prepare members' computers to run Cowork (local mode) under the HIPAA configuration. Covers the Claude Desktop policy, network limits, and local data.

The unified HIPAA configuration is an organization setting on Claude Enterprise plans, for organizations that handle protected health information (PHI) and have a Business Associate Agreement (BAA) with Anthropic. It includes chat, Claude Code (local mode), Cowork (local mode), unified Claude, Claude Code cloud sessions, scheduled tasks that run in the cloud, and Remote Control, and it restricts features in those products. It doesn't include Cowork in the cloud outside unified Claude.

Some organizations have the earlier HIPAA configuration for Claude Code (local mode) and Cowork (local mode) instead. On this page, "the HIPAA configuration" means either one. If your organization has [enabled HIPAA for chat only](https://support.claude.com/en/articles/17318731#h_d7ce2e58e2), it has neither one.

> [!NOTE]
>
> "(local mode)" means a local session, not a session that runs in the cloud. Local sessions run in one of these places:
>
> * Claude Code in the terminal
> * Claude Code in the Code tab of Claude Desktop
> * Cowork in Claude Desktop
>
> The Claude Code extensions for VS Code and JetBrains aren't part of (local mode). They keep working with the HIPAA configuration applied, but your BAA doesn't cover them. See the [Implementation Guide](https://trust.anthropic.com/resources?s=l1wrssd9hsbi4gak0tp5a6&name=%5Banthropic%5D-hipaa-ready-offering-implementation-guide) for the full list of Eligible Services.

This page is for the IT or security administrator who manages the macOS and Windows computers where members run [Cowork](/docs/cowork/overview) in Claude Desktop. Other readers start on a different page:

* **The Primary Owner, who applies the HIPAA configuration**: see [Unified Claude Coverage for HIPAA customers](https://support.claude.com/en/articles/17318731) for what your BAA covers and how to apply the configuration
* **Administrators who prepare computers for Claude Code in the terminal**: see [Set up Claude Code for a HIPAA-ready organization](https://code.claude.com/docs/en/hipaa-setup)
* **Administrators of a third-party deployment**: see [Legal and compliance](/docs/third-party/claude-desktop/legal). The HIPAA configuration doesn't apply to [Claude Desktop on third-party platforms](/docs/third-party/claude-desktop/overview)

The table shows when to do each part of the setup:

| When | What to do |
| :- | :- |
| Before the HIPAA configuration is applied | [Prepare computers](#prepare-computers-before-the-hipaa-configuration-is-applied) |
| After the HIPAA configuration is applied | Applying the configuration can turn Cowork off. [Check that Cowork is on and confirm the HIPAA configuration](#confirm-the-hipaa-configuration-in-claude-desktop) |
| Ongoing | [Manage Cowork data on each computer](#manage-cowork-data-on-each-computer) |
| When a member reports an error | [Troubleshoot Cowork on a managed computer](#troubleshoot-cowork-on-a-managed-computer) |

## Prepare computers before the HIPAA configuration is applied

We recommend that you complete the tasks in this section before the Primary Owner applies the HIPAA configuration.

Ask members to back up local work. After the configuration is applied, their computers can permanently delete Cowork (local mode) tasks that have been inactive for 30 days, or for [the cleanup period you set](#when-claude-desktop-deletes-cowork-tasks). Moving from the earlier (local mode) configuration doesn't delete local work. The cleanup that already runs on members' computers continues.

Some tasks need an Owner of your Claude organization, so arrange these requests early:

* **Your organization ID**, for the [Claude Desktop policy](#deploy-the-claude-desktop-policy)
* **The network setting for Cowork**, in [Limit network access for Cowork shell commands](#limit-network-access-for-cowork-shell-commands)
* **Checking that Cowork is on** after the configuration is applied, in [Confirm the HIPAA configuration in Claude Desktop](#confirm-the-hipaa-configuration-in-claude-desktop)

### Update Claude Desktop

The HIPAA configuration requires Claude Desktop v2.19675.0 or later. To read the installed version, see [Check your version](https://code.claude.com/docs/en/desktop#check-your-version).

For organizations with the HIPAA configuration, Anthropic's servers reject requests from versions older than the minimum version. Anthropic raises the minimum version over time.

On an older version, members see an **Update required** dialog that tells them to update Claude Desktop. The dialog's text names Code, but members see it in Cowork too. What the dialog offers depends on whether automatic updates are on:

* **Automatic updates are on**: the dialog has an **Update now** button
* **You turned off automatic updates** with the [`disableAutoUpdates`](/docs/third-party/claude-desktop/configuration#disableautoupdates) key: the dialog tells the member to ask their administrator. Deploy each new version with your device management tool. After the newer version is on the device, the dialog shows an **Update now** button instead on macOS, and on Windows computers where Claude Desktop was installed from the `.msix` package
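
To find outdated computers before members see the dialog, you can compare the versions your device management tool reports against the minimum. The following is a minimal sketch. It assumes versions are dotted numbers with an optional leading `v`, and the `inventory` entries and function names are hypothetical.

```python
MINIMUM = "2.19675.0"  # Current minimum; Anthropic raises it over time.


def parse_version(text):
    """Turn "v2.19675.0" into (2, 19675, 0) so each part compares as a number."""
    # Assumption: every part of the version is a plain integer.
    return tuple(int(part) for part in text.strip().lstrip("v").split("."))


def needs_update(installed, minimum=MINIMUM):
    """Return True when the installed version is older than the minimum."""
    return parse_version(installed) < parse_version(minimum)


# Hypothetical inventory: computer name mapped to installed version.
inventory = {"laptop-01": "2.19675.0", "laptop-02": "2.9999.0"}
outdated = [name for name, version in inventory.items() if needs_update(version)]
print(outdated)  # ['laptop-02']
```

The sketch compares numbers because a plain string comparison would rank `2.9999.0` above `2.19675.0`.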

### Allow network access for Claude Desktop

Allow the Anthropic hosts listed in [Desktop network access requirements](https://code.claude.com/docs/en/desktop#network-access-requirements) through your proxy and firewall. Claude Desktop reaches them over HTTPS on port 443. The setup on this page depends on three of those hosts, and the table shows what Claude Desktop uses each one for.

| Host | Needed for |
| :- | :- |
| `claude.ai` | Sign-in, the Claude Desktop interface, and your organization's settings |
| `api.anthropic.com` | Claude API requests, update checks, and the status that tells Claude Desktop the HIPAA configuration is on |
| `downloads.claude.ai` | The virtual machine image that Cowork runs shell commands in, the Claude Code binary, and app updates |
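
A quick probe from a managed computer can show whether these three hosts answer over HTTPS. This sketch sends a `HEAD` request to each host's root path and reports the result. The `probe` helper is hypothetical, and it assumes Python picks up the same proxy settings that Claude Desktop uses, which may not hold on your network.

```python
import urllib.error
import urllib.request

HOSTS = ["claude.ai", "api.anthropic.com", "downloads.claude.ai"]


def probe(host, opener=urllib.request.urlopen, timeout=5):
    """Hypothetical helper: describe how one host answers over HTTPS."""
    # An https:// URL with no port uses port 443.
    request = urllib.request.Request(f"https://{host}/", method="HEAD")
    try:
        # Assumption: urlopen uses the same proxy as Claude Desktop.
        with opener(request, timeout=timeout) as response:
            return f"HTTP {response.status}"
    except urllib.error.HTTPError as err:
        # Something answered, even if the status is an error.
        return f"HTTP {err.code}"
    except OSError as err:
        # DNS failure, timeout, TLS failure, or a refused proxy tunnel.
        return f"unreachable: {err}"


def probe_all(opener=urllib.request.urlopen):
    """Probe every host and return a host-to-result mapping."""
    return {host: probe(host, opener) for host in HOSTS}
```

Run `print(probe_all())` on the computer you want to test. An HTTP status shows only that something answered. A proxy that inspects TLS can return its own block page, so check your proxy logs for any error status.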

### Deploy the Claude Desktop policy

A Claude Desktop policy is a set of settings that your device management tool installs on each computer, as a configuration profile on macOS or as registry values on Windows. You can use one to restrict sign-in to your organization, turn off local MCP servers and desktop extensions, and keep session content out of [Cowork monitoring](/docs/cowork/monitoring) events.

The policy in this section is a sample that we recommend as a starting point. Your organization is responsible for deciding what its own environment needs and for confirming that its configuration meets those needs.

The following sample sets four keys that you could add to the Claude Desktop policy your organization deploys. If your organization doesn't deploy one yet, [Enterprise configuration](https://support.claude.com/en/articles/12622667-enterprise-configuration) explains how to deliver a policy with your device management tool.

> [tab] macOS
>
> Add these keys to a configuration profile for the `com.anthropic.claudefordesktop` preference domain:
>
> ```xml
> <key>forceLoginOrgUUID</key>
> <string>xxxxxxxx-xxxx-xxxx-xxxx-xxxxxxxxxxxx</string>
> <key>isLocalDevMcpEnabled</key>
> <string>false</string>
> <key>isDesktopExtensionEnabled</key>
> <string>false</string>
> <key>otlpContentCapture</key>
> <string>[]</string>
> ```

> [tab] Windows
>
> Write these values under `HKLM\SOFTWARE\Policies\Claude`:
>
> ```reg
> Windows Registry Editor Version 5.00
>
> [HKEY_LOCAL_MACHINE\SOFTWARE\Policies\Claude]
> "forceLoginOrgUUID"="xxxxxxxx-xxxx-xxxx-xxxx-xxxxxxxxxxxx"
> "isLocalDevMcpEnabled"="false"
> "isDesktopExtensionEnabled"="false"
> "otlpContentCapture"="[]"
> ```

The sample writes every value as a string, including `false` and `[]`. [Value types](/docs/third-party/claude-desktop/configuration-format#value-types) lists the other encodings Claude Desktop accepts.
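
If you manage both operating systems, generating both formats from one set of values keeps them from drifting apart. The following sketch writes the four sample keys as a property list and as `.reg` text. The function names are hypothetical, and it assumes your device management tool wraps the plain property list in a configuration profile for the `com.anthropic.claudefordesktop` domain.

```python
import plistlib

# Every value is a string, as in the sample. Replace the placeholder ID.
POLICY = {
    "forceLoginOrgUUID": "xxxxxxxx-xxxx-xxxx-xxxx-xxxxxxxxxxxx",
    "isLocalDevMcpEnabled": "false",
    "isDesktopExtensionEnabled": "false",
    "otlpContentCapture": "[]",
}


def to_plist(policy):
    """Return an XML property list that holds only the policy keys."""
    # Assumption: the device management tool adds the profile wrapper.
    return plistlib.dumps(policy, sort_keys=False)


def to_reg(policy):
    """Return the text of a .reg file for the Windows policy key."""
    lines = [
        "Windows Registry Editor Version 5.00",
        "",
        r"[HKEY_LOCAL_MACHINE\SOFTWARE\Policies\Claude]",
    ]
    for name, value in policy.items():
        # String values in .reg files escape backslashes and double quotes.
        escaped = value.replace("\\", "\\\\").replace('"', '\\"')
        lines.append(f'"{name}"="{escaped}"')
    return "\r\n".join(lines) + "\r\n"


print(to_plist(POLICY).decode("utf-8"))
print(to_reg(POLICY))
```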

> [!NOTE]
>
> The Claude Desktop policy is separate from Claude Code's managed settings, which [also apply to Cowork](#check-which-claude-code-managed-settings-apply-in-cowork).

#### What each Claude Desktop key does

The table shows what to set each key to and what Claude Desktop enforces for it. The key names link to the [configuration reference](/docs/third-party/claude-desktop/configuration), which describes third-party deployments. Some keys in that reference, such as `allowedEgressHosts` and `otlpEndpoint`, apply only to third-party deployments.

| Key | Value | What Claude Desktop enforces |
| :- | :- | :- |
| `forceLoginOrgUUID` | Your organization ID, which an Owner can copy from [claude.ai admin settings](https://claude.ai/admin-settings/organization) | After a member of your organization signs in, Claude Desktop switches them to your organization. Anyone else sees a page that reads "This account is not approved by your enterprise admin" and can only log out |
| [`isLocalDevMcpEnabled`](/docs/third-party/claude-desktop/configuration#islocaldevmcpenabled) | `false` | Members can't add local MCP servers to chat or Cowork. Local MCP servers that plugins provide stop loading too, including plugins your organization distributes. Claude Desktop also skips the setup that connects it to the Claude in Chrome extension |
| [`isDesktopExtensionEnabled`](/docs/third-party/claude-desktop/configuration#isdesktopextensionenabled) | `false` | Installed desktop extensions stop loading, and members can't install new ones |
| [`otlpContentCapture`](/docs/third-party/claude-desktop/configuration#otlpcontentcapture) | `[]` | Cowork monitoring events carry metadata only |

Cowork monitoring sends events to the OpenTelemetry collector that your organization sets up. When `otlpContentCapture` isn't set, those events can include prompt text, model responses, and tool inputs.

> [!WARNING]
>
> Check these values before you deploy:
>
> * **`otlpContentCapture`**: write the two characters `[]`. Claude Desktop reads an empty string as if the key weren't set, and Cowork monitoring events can then include prompt text, model responses, and tool inputs.
> * **`forceLoginOrgUUID`**: if you deploy a value that Claude Desktop can't read as an organization ID, nobody can use the app on that computer. Members see "Sign-in is blocked by this device’s configuration".
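
You can automate both checks before a deployment. This is a minimal sketch with a hypothetical `policy_problems` helper. It assumes an organization ID has the hyphenated 8-4-4-4-12 hexadecimal shape that the sample's placeholder suggests, and that the policy uses string values.

```python
import re

# Assumption: organization IDs match the shape of the sample's placeholder.
ORG_ID = re.compile(r"[0-9a-f]{8}(-[0-9a-f]{4}){3}-[0-9a-f]{12}", re.IGNORECASE)


def policy_problems(policy):
    """Hypothetical helper: list the values to fix before deploying."""
    problems = []
    if not ORG_ID.fullmatch(policy.get("forceLoginOrgUUID", "")):
        problems.append("forceLoginOrgUUID is missing or isn't shaped like an ID")
    # An empty string counts as unset, so require the two characters exactly.
    if policy.get("otlpContentCapture") != "[]":
        problems.append("otlpContentCapture must be the two characters []")
    return problems


# A draft that still has the placeholder ID and an empty capture value.
draft = {
    "forceLoginOrgUUID": "xxxxxxxx-xxxx-xxxx-xxxx-xxxxxxxxxxxx",
    "otlpContentCapture": "",
}
for problem in policy_problems(draft):
    print(problem)
```

The check catches a leftover placeholder or a truncated ID. It can't tell whether a well-formed ID belongs to your organization.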

#### Confirm the Claude Desktop policy loaded

Claude Desktop applies these keys when it starts. Before you run the checks, quit Claude Desktop on a managed computer and open it again. The table shows how to check each key.

| Key | How to check it |
| :- | :- |
| `isLocalDevMcpEnabled` | After the `isDesktopExtensionEnabled` check in the next row passes, open the [**Local MCP servers** settings](https://claude.ai/desktop/settings/desktop/developer) in a browser on that computer. Claude Desktop shows a notice that developer MCP servers are disabled on this device |
| `isDesktopExtensionEnabled` | In a browser on that computer, open the [**Extensions** page in **Settings**](https://claude.ai/desktop/settings/desktop/extensions). Claude Desktop shows "Extensions are disabled on this device" |
| `forceLoginOrgUUID` | Sign in with an account that isn't in your organization. Claude Desktop shows "This account is not approved by your enterprise admin" |
| `otlpContentCapture` | Run a Cowork task and read the events your [Cowork monitoring](/docs/cowork/monitoring) collector receives. They contain no prompt text, model responses, or tool inputs |

The first two checks show that a feature is off on that computer, not which setting turned it off. To see what Claude Desktop read from the policy, go to **Help > Troubleshooting > Generate Diagnostic Report** and click **Export to file**. In the saved `.zip` file, `managed-config.txt` lists `isLocalDevMcpEnabled` and `isDesktopExtensionEnabled` with their values, and marks a value as a default if the policy didn't set it. If the report has no such file, Claude Desktop didn't read any key from the policy.
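
To review reports from several computers, you can pull the relevant lines out of each archive. This sketch makes no assumption about the layout of `managed-config.txt` beyond each key name appearing on the same line as its value in UTF-8 text. The `policy_lines` helper is hypothetical.

```python
import zipfile

KEYS = ("isLocalDevMcpEnabled", "isDesktopExtensionEnabled")


def policy_lines(report):
    """Hypothetical helper: return the report lines that mention either key.

    `report` is a path or a binary file object. Returns None when the
    archive has no managed-config.txt, meaning no policy key was read.
    """
    with zipfile.ZipFile(report) as archive:
        # Match on the file name, wherever it sits inside the archive.
        names = [n for n in archive.namelist() if n.endswith("managed-config.txt")]
        if not names:
            return None
        # Assumption: UTF-8 text with each key and its value on one line.
        text = archive.read(names[0]).decode("utf-8", errors="replace")
    return [line for line in text.splitlines() if any(key in line for key in KEYS)]
```

Call `policy_lines` with the path of the exported `.zip` file, then read the returned lines for values marked as defaults.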

### Check which Claude Code managed settings apply in Cowork

Cowork runs Claude Code on the member's computer, so Claude Code's [managed settings](https://code.claude.com/docs/en/managed-settings) apply to Cowork tasks as well as to the terminal.

To control how long a computer keeps Cowork tasks, set [`cleanupPeriodDays`](#when-claude-desktop-deletes-cowork-tasks). It's a Claude Code managed setting, not a Claude Desktop policy key, so you deliver it through Claude Code's managed settings even if your organization uses only Cowork. [Deploy managed settings](https://code.claude.com/docs/en/hipaa-setup#deploy-managed-settings) on the Claude Code setup page has a sample that sets it.

Cowork tasks read only the managed settings that are on the computer itself:

* **A `managed-settings.json` file on the computer, or a Claude Code policy from your device management tool**: Cowork tasks read these settings
* **[Server-managed settings](https://code.claude.com/docs/en/server-managed-settings)**: Cowork tasks never receive them. Keep the file or the device management policy on each computer even when an Owner delivers the same keys from claude.ai

`cleanupPeriodDays` is the exception, because Claude Desktop reads it rather than the Cowork task. [When Claude Desktop deletes Cowork tasks](#when-claude-desktop-deletes-cowork-tasks) lists the sources Claude Desktop reads.

The table shows what Cowork does with the keys from the Claude Code setup page, and with other Claude Code keys that change how Cowork works.

| Claude Code key | What happens in Cowork |
| :- | :- |
| `cleanupPeriodDays` | With the HIPAA configuration applied, Claude Desktop [deletes inactive Cowork tasks](#when-claude-desktop-deletes-cowork-tasks) after this many days |
| `allowedProviders` | With `anthropic` in the list, Cowork tasks start as usual. Without it, no Cowork task starts |
| `forceLoginMethod`, `forceLoginOrgUUID` | Cowork tasks skip both checks, because Claude Desktop signs the task in. Set `forceLoginOrgUUID` in the [Claude Desktop policy](#deploy-the-claude-desktop-policy) |
| `permissions.deny` | A rule that denies `Bash` with no pattern also stops Claude from running shell commands in Cowork |
| `allowManagedPermissionRulesOnly` | In a Cowork task that asks before edits, Claude can't write to the folders a member connects until you [add allow rules for those folders](https://code.claude.com/docs/en/managed-settings#keep-cowork-folder-access-when-only-managed-rules-apply) |
| `allowManagedMcpServersOnly` with an empty `allowedMcpServers` | The key doesn't apply to connectors or Cowork's built-in tools. MCP servers that plugins provide are blocked |
| `disableSideloadFlags` | Claude Desktop passes no plugins to Cowork tasks |
| `sandbox.enabled` with `sandbox.failIfUnavailable` | On Windows, Cowork tasks fail with [Sandbox required but unavailable](#sandbox-required-but-unavailable) |
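
The rows that restrict or block Cowork can be turned into a check on a `managed-settings.json` file. The following is a sketch with a hypothetical `cowork_warnings` helper. It assumes dotted names such as `permissions.deny` are nested JSON objects, that `allowedProviders` is a list of strings, and that a missing key has no effect.

```python
import json


def cowork_warnings(settings, windows):
    """Hypothetical helper: list managed settings that limit Cowork tasks."""
    warnings = []
    # Assumption: a missing allowedProviders key doesn't restrict providers.
    providers = settings.get("allowedProviders")
    if providers is not None and "anthropic" not in providers:
        warnings.append("No Cowork task starts")
    # Only the bare "Bash" rule matches; a rule with a pattern doesn't.
    if "Bash" in settings.get("permissions", {}).get("deny", []):
        warnings.append("Claude can't run shell commands")
    if settings.get("allowManagedPermissionRulesOnly"):
        warnings.append("Connected folders may need allow rules")
    if settings.get("allowManagedMcpServersOnly") and settings.get("allowedMcpServers") == []:
        warnings.append("MCP servers from plugins are blocked")
    if settings.get("disableSideloadFlags"):
        warnings.append("Cowork tasks get no plugins")
    sandbox = settings.get("sandbox", {})
    if windows and sandbox.get("enabled") and sandbox.get("failIfUnavailable"):
        warnings.append("Cowork tasks fail on Windows")
    return warnings


# Hypothetical file contents.
sample = json.loads("""{
  "permissions": {"deny": ["Bash"]},
  "sandbox": {"enabled": true, "failIfUnavailable": true}
}""")
print(cowork_warnings(sample, windows=True))
```

A warning isn't always a mistake. Some of these restrictions may be what your organization wants.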

Apart from `cleanupPeriodDays`, Claude Code's managed settings stop applying to Cowork if the Claude Desktop policy sets `requireCoworkFullVmSandbox` to `true`. With that key set, Claude Code runs inside Cowork's virtual machine, where it [doesn't read the computer's managed settings](https://code.claude.com/docs/en/managed-settings#where-and-when-a-policy-applies). If you rely on those settings for Cowork, leave the key out of the Claude Desktop policy.

### Limit network access for Cowork shell commands

Cowork runs shell commands in a virtual machine (VM) on the member's computer. An Owner uses your organization's settings to control which hosts the VM can reach.

To restrict those hosts, ask an Owner to go to [**Organization settings > Capabilities**](https://claude.ai/admin-settings/capabilities) and turn off the **Allow network egress** toggle under **Code execution**. Turning the toggle off has these effects:

* **Cowork**: the VM reaches only `anthropic.com` and `claude.com` hosts, plus your OpenTelemetry collector if [Cowork monitoring](/docs/cowork/monitoring) is set up
* **Chat**: the toggle also applies to code execution in chat
* **[Web search](#turn-off-web-search-in-cowork) and connectors**: neither goes through the VM, so the toggle doesn't limit them

If Cowork tasks need other hosts, such as a package registry, the Owner turns on the **Allow network egress** toggle and uses these controls:

* **Domain allowlist**: the Owner selects a preset list of domains. With the HIPAA configuration applied, the **All domains** option is unavailable
* **Additional allowed domains**: the Owner adds each domain your organization needs

If **All domains** is still selected when your organization applies the HIPAA configuration, the VM reaches only `anthropic.com` and `claude.com` hosts, plus your OpenTelemetry collector if Cowork monitoring is set up. Entries in **Additional allowed domains** have no effect. To avoid or undo this, ask the Owner to select a different **Domain allowlist** option.

Applying the unified configuration, including a move from the earlier one, turns off the **Allow network egress** toggle unless an Owner accepted its terms. If Cowork tasks need other hosts, ask an Owner to turn it on. Applying the unified configuration can turn off other settings too. See [Unified Claude Coverage for HIPAA customers](https://support.claude.com/en/articles/17318731).
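
The way these settings combine under the HIPAA configuration can be sketched as a small model. It illustrates the rules in this section and isn't how the product computes them. The function, the preset name, and the example domains are hypothetical, and it assumes the `anthropic.com` and `claude.com` hosts and the collector stay reachable when a preset is selected.

```python
BASELINE = {"anthropic.com", "claude.com"}


def vm_domains(egress_on, allowlist, preset_domains, additional, collector=None):
    """Hypothetical model: domains the VM reaches with HIPAA applied."""
    domains = set(BASELINE)
    if collector:
        # Only present when Cowork monitoring is set up.
        domains.add(collector)
    # A leftover "All domains" choice behaves like the toggle being off,
    # and additional domains have no effect.
    if not egress_on or allowlist == "All domains":
        return domains
    # Assumption: baseline hosts stay reachable alongside a preset.
    return domains | set(preset_domains) | set(additional)


extra = ["registry.example.com"]  # Hypothetical package registry.
print(sorted(vm_domains(True, "All domains", [], extra)))
# ['anthropic.com', 'claude.com']
print(sorted(vm_domains(True, "example preset", [], extra)))
# ['anthropic.com', 'claude.com', 'registry.example.com']
```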

### Turn off web search in Cowork

Web search in Cowork follows your organization's web search setting. Applying the HIPAA configuration doesn't change it. If web search is on and your organization's own policy forbids it, turn it off at one of these levels:

* **For your whole organization, in chat and Cowork**: ask an Owner to go to [**Organization settings > Capabilities**](https://claude.ai/admin-settings/capabilities) and turn off the **Web search** toggle under **Data sources**
* **For Cowork and the Code tab on managed computers**: add the [`disabledBuiltinTools`](/docs/third-party/claude-desktop/configuration#disabledbuiltintools) key to the [Claude Desktop policy](#deploy-the-claude-desktop-policy)

The `disabledBuiltinTools` key takes a list of tool names, written as a string:

> [tab] macOS
>
> Add the key to the profile for the `com.anthropic.claudefordesktop` preference domain:
>
> ```xml
> <key>disabledBuiltinTools</key>
> <string>["WebSearch"]</string>
> ```

> [tab] Windows
>
> Add the value under `HKLM\SOFTWARE\Policies\Claude`:
>
> ```reg
> "disabledBuiltinTools"="[\"WebSearch\"]"
> ```

After a member restarts Claude Desktop, Claude can't search the web in Cowork tasks or Code tab sessions on that computer.

> [!WARNING]
>
> If you deploy a `disabledBuiltinTools` value that Claude Desktop can't read as a list, Claude Desktop turns off every built-in tool.
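
Building the value with a JSON encoder avoids hand-escaping mistakes. This sketch assumes, based on the samples above, that the string is a JSON array of tool names. Both helper functions are hypothetical.

```python
import json


def is_tool_list(value):
    """Return True when the string parses as a list of tool names."""
    # Assumption: the value is a JSON array of strings.
    try:
        parsed = json.loads(value)
    except json.JSONDecodeError:
        return False
    return isinstance(parsed, list) and all(isinstance(t, str) for t in parsed)


def reg_line(value):
    """Return the .reg line, with backslashes and quotes escaped."""
    escaped = value.replace("\\", "\\\\").replace('"', '\\"')
    return f'"disabledBuiltinTools"="{escaped}"'


value = json.dumps(["WebSearch"])
print(value)  # ["WebSearch"]
print(reg_line(value))  # "disabledBuiltinTools"="[\"WebSearch\"]"
print(is_tool_list("WebSearch"))  # False
```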

## Confirm the HIPAA configuration in Claude Desktop

Run this check on one managed computer after the Primary Owner applies the HIPAA configuration.

**1. Ask an Owner to check that Cowork is on**

Applying the HIPAA configuration can turn Cowork off for your organization. Ask an Owner to go to [**Organization settings > Cowork**](https://claude.ai/admin-settings/cowork) and make sure the **Enable for your organization** toggle is on.

**2. Restart Claude Desktop**

Quit Claude Desktop and open it again.

**3. Check the account menu**

Confirm that the account menu shows a **HIPAA configured** label. For members without unified Claude, the title bar shows it too. On a Mac, open the sidebar to see the title bar's label.

**4. Check your monitoring events**

If your organization uses [Cowork monitoring](/docs/cowork/monitoring), run a Cowork task. Confirm that the events your collector receives contain no prompt text, model responses, or tool inputs.
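
One way to run the monitoring check is to put a unique marker in a test prompt, ask Claude to repeat it, and then search the collected events for it. This sketch assumes your collector can export events to uncompressed files in a folder. The marker format and both function names are hypothetical.

```python
import uuid
from pathlib import Path


def make_marker():
    """Return a unique string, free of PHI, to paste into a test prompt."""
    return f"hipaa-check-{uuid.uuid4().hex}"


def files_with_marker(export_dir, marker):
    """Return the exported files that contain the marker."""
    # Assumption: exports are uncompressed, so the text appears as raw bytes.
    needle = marker.encode("utf-8")
    return sorted(
        path
        for path in Path(export_dir).rglob("*")
        if path.is_file() and needle in path.read_bytes()
    )
```

An empty result is meaningful only if the test task's events reached the export folder, so confirm that first.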

The **HIPAA configured** label is the same under either configuration, so it doesn't confirm that the unified one is applied. To confirm that, ask an Owner to go to [**Organization settings > Data and privacy**](https://claude.ai/admin-settings/data-privacy-controls) and look for a **Unified HIPAA configuration** row with a check mark. An organization can have the unified configuration even when that row doesn't appear. If the row is missing, ask your Anthropic account team, or [Anthropic Support](https://support.claude.com) if you don't have one.

The [HIPAA feature availability table](https://support.claude.com/en/articles/8114513-business-associate-agreements-baa-for-commercial-customers) lists which Cowork features are off with the earlier (local mode) configuration applied, and which ones an Owner can turn back on. For the unified configuration, see [Unified Claude Coverage for HIPAA customers](https://support.claude.com/en/articles/17318731).

After unified Claude is on for a member, tasks they start in a conversation run in the cloud. If Cowork is also on for them, a new scheduled task, or a new task in an existing local project, can still run on their computer.

To keep some members on Cowork (local mode), set their role to **Custom** and make sure every [custom role](https://support.claude.com/en/articles/13930452) they have includes Cowork and leaves out **Chat and Cowork unified**. A role set to **All capabilities** or **All generally available** includes **Chat and Cowork unified**. When an Owner turns on the **Chat and Cowork unified** toggle, a list of roles opens with the eligible custom roles already selected. Clear the selection for these members' roles before confirming.
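
The role rule can be sketched as a check to run against your own list of members. The data shape is an assumption for illustration: each custom role is a set of the option names selected for it, copied by hand from the admin settings. The function name is hypothetical.

```python
# Any of these options gives a role "Chat and Cowork unified".
INCLUDES_UNIFIED = {
    "Chat and Cowork unified",
    "All capabilities",
    "All generally available",
}


def stays_on_local_cowork(role, custom_roles):
    """Hypothetical check: does this member meet the rule for local mode?"""
    if role != "Custom" or not custom_roles:
        return False
    # Assumption: each custom role is a set of selected option names.
    # Every role must include Cowork and none of the unified options.
    return all(
        "Cowork" in options and not options & INCLUDES_UNIFIED
        for options in custom_roles
    )


print(stays_on_local_cowork("Custom", [{"Cowork"}]))  # True
print(stays_on_local_cowork("Custom", [{"Cowork"}, {"All capabilities"}]))  # False
```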

> [!WARNING]
>
> Turning on unified Claude doesn't pause the cleanup on members' computers. Claude Desktop still permanently deletes Cowork (local mode) tasks that stay inactive for longer than [`cleanupPeriodDays`](#when-claude-desktop-deletes-cowork-tasks), which is 30 days by default. Before an Owner turns on unified Claude, ask members to copy any work they need out of their [task folders](#where-cowork-stores-data) to a location your records policy allows.

## Manage Cowork data on each computer

Cowork (local mode) stores task data on each member's computer. Securing and deleting that data is your organization's responsibility.

### Where Cowork stores data

Cowork keeps most of its data in the Claude Desktop data folder, which is in a different place on each operating system:

* **macOS**: `~/Library/Application Support/Claude`
* **Windows**: `%APPDATA%\Claude`, or `%LOCALAPPDATA%\Packages\Claude_pzs8sxrjxfjjc\LocalCache\Roaming\Claude` if Claude Desktop came from the installer downloaded from Anthropic. Check both locations for a `local-agent-mode-sessions` folder

The table shows what each location holds, and whether Claude Desktop deletes it with the HIPAA configuration applied. It isn't a complete list of the files in the Claude Desktop data folder.

| Location | What it holds | Deleted automatically |
| :- | :- | :- |
| Task folders in `local-agent-mode-sessions`, in the Claude Desktop data folder | One folder per Cowork task, with the task's transcript, uploaded files, and outputs | Yes, [after `cleanupPeriodDays`](#when-claude-desktop-deletes-cowork-tasks), except folders for background sessions that Dispatch created |
| Everything else in `local-agent-mode-sessions`, in the Claude Desktop data folder | Data that Cowork keeps between tasks, such as memory and plugins | No |
| `vm_bundles`, in the Claude Desktop data folder | The disk images of the virtual machine that runs shell commands | No |
| The Cowork files folder, `~/Claude` by default | Artifacts, scheduled tasks, and project files | No |
| Folders a member connects to a task | The member's own files, including any that Claude created or changed there | No |

On Windows, `~` means `%USERPROFILE%`.

To find a member's Cowork files folder, go to **Settings > Cowork** in Claude Desktop and read the path under **Cowork files**. Members can change the folder, and some computers use `~/Documents/Claude`.
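
For an inventory of local data, a script can report which of these locations exist for one member. This sketch uses only the paths in this section, and the function names are hypothetical. It assumes it runs as the member, and it misses a Cowork files folder that the member moved and any folders connected to a task.

```python
import os
import sys
from pathlib import Path


def data_folders(platform, env, home):
    """Return the possible Claude Desktop data folders for a platform."""
    if platform == "darwin":
        return [home / "Library" / "Application Support" / "Claude"]
    if platform == "win32":
        package = Path(env["LOCALAPPDATA"]) / "Packages" / "Claude_pzs8sxrjxfjjc"
        return [
            Path(env["APPDATA"]) / "Claude",
            package / "LocalCache" / "Roaming" / "Claude",
        ]
    return []


def existing_locations(platform, env, home):
    """Return the known Cowork data locations that exist on disk."""
    candidates = [
        folder / name
        for folder in data_folders(platform, env, home)
        for name in ("local-agent-mode-sessions", "vm_bundles")
    ]
    # Assumption: the Cowork files folder is in one of these two places.
    candidates += [home / "Claude", home / "Documents" / "Claude"]
    return [path for path in candidates if path.is_dir()]


for location in existing_locations(sys.platform, os.environ, Path.home()):
    print(location)
```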

### When Claude Desktop deletes Cowork tasks

You can set `cleanupPeriodDays` in Claude Code's [managed settings](https://code.claude.com/docs/en/hipaa-setup#deploy-managed-settings) to the number of days your records policy lets a computer keep Cowork tasks. The value must be a whole number of 1 or more. Without a managed value, Claude Desktop uses the value in the member's `~/.claude/settings.json`, or 30 days if that file doesn't set one.

If your organization also uses [server-managed settings](https://code.claude.com/docs/en/server-managed-settings), have an Owner set `cleanupPeriodDays` there too. Claude Desktop reads server-managed settings for this check, and [uses one managed source at a time](https://code.claude.com/docs/en/managed-settings#how-claude-code-combines-managed-sources).
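
The following sketch validates the value and produces a minimal settings fragment. It assumes `cleanupPeriodDays` is a top-level JSON number. The helper names and the 14-day period are hypothetical, so use the period your records policy sets.

```python
import json


def is_valid_period(days):
    """Return True for a whole number of 1 or more."""
    # An exact type check rejects True, 14.5, and the string "14".
    return type(days) is int and days >= 1


def cleanup_settings(days):
    """Return JSON text that sets only cleanupPeriodDays."""
    if not is_valid_period(days):
        raise ValueError("cleanupPeriodDays must be a whole number of 1 or more")
    # Assumption: the key sits at the top level of the settings file.
    return json.dumps({"cleanupPeriodDays": days}, indent=2)


print(cleanup_settings(14))  # Hypothetical 14-day period.
```

If you already deploy a `managed-settings.json` file, add the key to that file instead of replacing it.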

With the HIPAA configuration applied, Claude Desktop deletes Cowork tasks that have been inactive for longer than `cleanupPeriodDays`, including starred and archived ones. Running or opening a task counts as activity. Task folders for background sessions that Dispatch created stay until you delete them.

Claude Desktop checks for tasks to delete after it starts, and every six hours while it stays open. The check needs all of these conditions:

* **Claude Desktop is open**: a computer where nobody opens the app keeps its data
* **The member who owns the tasks is signed in**: after a member signs out, their tasks stay on the computer
* **The member is switched to your organization**: while a member stays switched to another organization, your organization's tasks stay on the computer
* **The computer is online**: an offline computer keeps its data
* **Claude Desktop can read `cleanupPeriodDays`**: if `managed-settings.json` can't be parsed, Claude Desktop skips the check and deletes nothing. The same happens when no managed value is set and the member's settings file can't be parsed or sets an invalid value
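
The order in which the value is resolved, and how it applies to one task, can be sketched as follows. This models the rules in this section and isn't Claude Desktop's implementation. It assumes the first four conditions already hold, that there's a single managed source, and that a managed value is valid. The function names are hypothetical.

```python
import json
from datetime import datetime, timedelta

DEFAULT_DAYS = 30


def cleanup_days(managed_text, member_text):
    """Return the period in days, or None when the check is skipped.

    Each argument is a settings file's text, or None if the file is absent.
    """
    try:
        managed = json.loads(managed_text) if managed_text is not None else {}
        if "cleanupPeriodDays" in managed:
            # Assumption: a managed value is already valid.
            return managed["cleanupPeriodDays"]
        member = json.loads(member_text) if member_text is not None else {}
    except json.JSONDecodeError:
        return None  # A file that had to be read can't be parsed.
    days = member.get("cleanupPeriodDays", DEFAULT_DAYS)
    return days if type(days) is int and days >= 1 else None


def would_delete(last_active, now, days, dispatch_background=False):
    """Return True when a task has been inactive for longer than the period."""
    if days is None or dispatch_background:
        return False
    return now - last_active > timedelta(days=days)


days = cleanup_days(None, None)
print(days)  # 30
print(would_delete(datetime(2025, 1, 1), datetime(2025, 2, 15), days))  # True
```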

> [!WARNING]
>
> With the HIPAA configuration applied, ask members to copy any work they need out of their [task folders](#where-cowork-stores-data) before you give them access to Claude Code. That includes moving them from a **Chat** seat to a **Chat + Claude Code** seat. Afterwards, their computers can permanently delete Cowork (local mode) tasks that have been inactive for longer than `cleanupPeriodDays`, which is 30 days by default.
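
Because the deletion is permanent, it helps to verify each copy. This sketch copies one task folder and compares every file with its original. The `copy_task_folder` helper is hypothetical, and it assumes the task isn't running during the copy and that your records policy allows the destination.

```python
import filecmp
import shutil
from pathlib import Path


def copy_task_folder(task_folder, destination):
    """Hypothetical helper: copy one task folder and verify its files."""
    source = Path(task_folder)
    target = Path(destination) / source.name
    # copytree raises FileExistsError instead of overwriting an earlier copy.
    shutil.copytree(source, target)
    # Assumption: nothing writes to the source while this comparison runs.
    for path in source.rglob("*"):
        if path.is_file():
            copy = target / path.relative_to(source)
            # shallow=False compares contents, not only size and timestamp.
            if not filecmp.cmp(path, copy, shallow=False):
                raise OSError(f"copy differs from original: {path}")
    return target
```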

### Offboard a member

Removing a member from your organization doesn't delete Cowork data on their computer, and neither does signing out of Claude Desktop. To remove all of it, you can wipe the computer with your device management tool.

## Troubleshoot Cowork on a managed computer

Each entry in this section is headed by the message or symptom a member reports.

### Sandbox required but unavailable

On Windows, Cowork tasks fail with a message that starts "Sandbox required but unavailable" when Claude Code's managed settings set both `sandbox.enabled` and `sandbox.failIfUnavailable` to `true`.

Remove the `sandbox` block from the Claude Code managed settings that your Windows computers use, whether that's a `managed-settings.json` file or a registry policy. Cowork still runs shell commands in its own virtual machine.
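
For the file case, a script can derive the Windows settings from a file you share with other platforms. This is a minimal sketch that assumes `sandbox` is a top-level JSON object. The helper name and the sample contents are hypothetical.

```python
import json


def without_sandbox(text):
    """Hypothetical helper: return the settings JSON minus the sandbox block."""
    settings = json.loads(text)
    # Assumption: sandbox is a top-level key. Every other key is kept.
    settings.pop("sandbox", None)
    return json.dumps(settings, indent=2)


shared = """{
  "cleanupPeriodDays": 30,
  "sandbox": {"enabled": true, "failIfUnavailable": true}
}"""
print(without_sandbox(shared))
```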

### Update required

The computer runs a version of Claude Desktop older than the minimum required for the HIPAA configuration. See [Update Claude Desktop](#update-claude-desktop).

### This account is not approved by your enterprise admin

The member signed in with an account that isn't in the organization that `forceLoginOrgUUID` names. See [What each Claude Desktop key does](#what-each-claude-desktop-key-does).

### Sign-in is blocked by this device’s configuration

Claude Desktop can't read the `forceLoginOrgUUID` value in the Claude Desktop policy. Correct the value, deploy the policy again, and restart Claude Desktop. See [Deploy the Claude Desktop policy](#deploy-the-claude-desktop-policy).

### The HIPAA configured label is missing

Restart Claude Desktop, then open the account menu. Members who have unified Claude see the label only there. If the account menu doesn't show it, check these causes in order:

1. **The wrong organization**: confirm in the account menu that the member is signed in with their work account. If the menu lists more than one organization, confirm that your Claude Enterprise organization is selected
2. **The HIPAA configuration isn't applied yet**: ask the Primary Owner to check [**Organization settings > Data and privacy**](https://claude.ai/admin-settings/data-privacy-controls). To find out what that page shows after the configuration is applied, see [Unified Claude Coverage for HIPAA customers](https://support.claude.com/en/articles/17318731)

### Restrictions remain after a member switches organizations

Restart Claude Desktop. After Claude Desktop has run under the HIPAA configuration, it keeps some restrictions until it restarts, whichever organization the member switches to.

## Related resources

* [Set up Claude Code for a HIPAA-ready organization](https://code.claude.com/docs/en/hipaa-setup)
* [Cowork monitoring](/docs/cowork/monitoring)
* [Claude Code managed settings](https://code.claude.com/docs/en/managed-settings)