# Monitoring
Source: https://claude.com/docs/cowork/monitoring

Track Cowork usage and activity across your organization with OpenTelemetry

Cowork exports events through [OpenTelemetry](https://opentelemetry.io/) (OTel), using the OTel logs/events protocol. The events give you visibility into user prompts, model responses, API requests, tool usage, and errors across your organization.

> [!NOTE]
>
> Monitoring is available for Team and Enterprise plans. For sessions that run on a user's computer, OTel monitoring requires Claude Desktop version 1.1.4173 or later.

To retrieve the transcripts of Cowork sessions on request, see [Retrieve session transcripts](https://platform.claude.com/docs/en/manage-claude/compliance-sessions) in the Compliance API documentation. Transcript retrieval requires an Enterprise plan.

## Setup

To configure monitoring:

1. Go to **Organization settings > Data and privacy**

2. Under **Monitoring**, find the item for Cowork, such as **Cowork and Cowork in the cloud**

3. Configure the following fields:

   | Field | Description | Example |
   | - | - | - |
   | **OTLP endpoint** | Your OpenTelemetry collector URL. See [Collector requirements for cloud sessions](#collector-requirements-for-cloud-sessions). | `https://collector.example.com` |
   | **OTLP protocol** | Transport protocol | `http/json` or `http/protobuf` |
   | **OTLP headers** | Authentication headers for your collector | `Authorization=Bearer your-token` |
   | **Resource attributes** | OTel resource attributes attached to exported events | `deployment.environment=prod,team=platform` |
   | **Content capture** | Optional. Content that events carry in addition to metadata. See [Set content capture for your organization](#set-content-capture-for-your-organization). | **Tool inputs** |

4. Save your settings

5. Start a new Cowork session. Cowork loads settings when a session starts, so sessions that are already running can keep the old configuration.

> [!NOTE]
>
> By default, Cowork runs the OTel exporter on the user's device and sends events over that device's network connection. Make sure your collector is reachable from users' devices.
>
> You don't need to add your collector to the **Additional allowed domains** field in **Organization settings > Capabilities**. If sessions run in the Cowork VM and your organization restricts network egress, Cowork adds your collector's hostname to the session's allowlist for you.
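
One way to check that a device can reach your collector is to send it a single test log record. The following is a minimal sketch, assuming the collector accepts OTLP over HTTP with JSON at the standard `/v1/logs` path. The helper names and the `cowork-probe` service name are hypothetical.

```python
import json
import time
import urllib.error
import urllib.request


def build_probe(endpoint, headers):
    """Build a POST request that carries one OTLP JSON log record."""
    payload = {
        "resourceLogs": [{
            "resource": {"attributes": [
                # Hypothetical service name, so probes stay separate from real events.
                {"key": "service.name", "value": {"stringValue": "cowork-probe"}},
            ]},
            "scopeLogs": [{"logRecords": [{
                "timeUnixNano": str(time.time_ns()),
                "body": {"stringValue": "connectivity probe"},
            }]}],
        }]
    }
    return urllib.request.Request(
        endpoint.rstrip("/") + "/v1/logs",  # standard OTLP/HTTP logs path
        data=json.dumps(payload).encode("utf-8"),
        headers={"Content-Type": "application/json", **headers},
        method="POST",
    )


def send_probe(request):
    """Return the HTTP status code. Raises URLError if the host is unreachable."""
    try:
        with urllib.request.urlopen(request, timeout=10) as response:
            return response.status
    except urllib.error.HTTPError as error:
        return error.code
```

Run `send_probe(build_probe("https://collector.example.com", {"Authorization": "Bearer your-token"}))` from a user's device with your own values. Repeating the call with an empty headers dictionary shows whether the collector rejects unauthenticated requests.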

### Collector requirements for cloud sessions

To receive events from Cowork sessions that run in the cloud, your collector must be reachable from the public internet, because those events come from Anthropic's servers. For these sessions, the URL you enter in the **OTLP endpoint** field in **Organization settings > Data and privacy** must also meet these requirements, among others:

* The URL starts with `https://`
* The URL has no username or password in it
* The URL uses a hostname, not an IP address
* The hostname uses only the letters a to z, digits, hyphens, and dots
* The hostname resolves in public DNS, and only to public IP addresses

If the URL doesn't meet these requirements, Cowork sessions that run in the cloud send no events to it. You can still save the settings, and sessions on users' devices can send events to that URL.

For cloud sessions, make your collector available on port 443, the port that an `https://` URL uses when it names no port. If the URL names another port, such as `:4318`, events from cloud sessions can fail to reach your collector. If your collector listens on another port, put a load balancer or reverse proxy that listens on port 443 in front of it. Then enter the URL of that load balancer or reverse proxy in the **OTLP endpoint** field in **Organization settings > Data and privacy**.
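
You can check a URL against these rules before you save it. The following sketch covers only the requirements listed in this section and the port guidance, so an empty result doesn't prove that cloud sessions accept the URL. The function names are hypothetical.

```python
import ipaddress
import re
import socket
from urllib.parse import urlsplit


def resolve(host):
    """Return the IP addresses that this machine's DNS gives for host."""
    return {info[4][0] for info in socket.getaddrinfo(host, 443)}


def is_ip_address(host):
    try:
        ipaddress.ip_address(host)
    except ValueError:
        return False
    return True


def check_endpoint(url, resolver=resolve):
    """Return a list of problems; covers only the rules listed on this page."""
    problems = []
    parts = urlsplit(url)
    host = parts.hostname or ""  # urlsplit lowercases the hostname

    if not url.startswith("https://"):
        problems.append("doesn't start with https://")
    if parts.username is not None or parts.password is not None:
        problems.append("contains a username or password")

    if is_ip_address(host):
        problems.append("uses an IP address instead of a hostname")
    elif not re.fullmatch(r"[a-z0-9.-]+", host):
        problems.append("hostname has characters that aren't allowed")
    else:
        try:
            addresses = resolver(host)
        except OSError:  # includes DNS lookup failures
            addresses = set()
        if not addresses:
            problems.append("hostname doesn't resolve")
        elif not all(ipaddress.ip_address(a).is_global for a in addresses):
            problems.append("hostname resolves to a non-public address")

    if parts.port not in (None, 443):
        problems.append(f"names port {parts.port} instead of 443")
    return problems


# A stub resolver keeps this example offline.
print(check_endpoint("https://collector.example.com:4318", lambda host: {"8.8.8.8"}))
# ['names port 4318 instead of 443']
```

The default resolver uses the DNS of the machine that runs the check. Run it from outside your corporate network, because internal DNS can give a different answer than public DNS.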

If a firewall in front of your collector filters requests by IP address, allow all of [Anthropic's outbound IP addresses](https://platform.claude.com/docs/en/api/ip-addresses#outbound-ip-addresses).

> [!WARNING]
>
> Because your collector is reachable from the public internet, configure it to require authentication. Use a credential that can only send events, and enter it as a header in the **OTLP headers** field in **Organization settings > Data and privacy**.

With customer-managed encryption keys (CMEK), cloud sessions send no events. See [What CMEK covers on Claude Enterprise](https://platform.claude.com/docs/en/manage-claude/cmek-coverage-claude-enterprise).

To find out whether events from cloud sessions carry content, see [Content capture settings by session type](#content-capture-settings-by-session-type).

## Content capture

Events can carry content, such as user prompt text, model response text, and tool inputs, in addition to metadata. You choose which content your collector receives with these settings:

* **Content capture**: checkboxes in **Organization settings > Data and privacy** that you set once for your organization
* **`otlpContentCapture`**: a [managed configuration key](/docs/third-party/claude-desktop/configuration#otlpcontentcapture), also called a device policy, that you deploy to each user's device. Cowork sessions that run on that device follow the key. Cowork sessions that run in the cloud and start from Claude Desktop on that device [can follow it too](#content-capture-settings-by-session-type). A chat in the [unified Claude experience](https://support.claude.com/en/articles/16761823-claude-cowork-and-chat-are-one-claude) follows the checkboxes and not the key.

Find the settings that a session follows under [Content capture settings by session type](#content-capture-settings-by-session-type), and what a change does to sessions that already started under [When a content capture change takes effect](#when-a-content-capture-change-takes-effect). To keep content out of events, see [Send metadata only](#send-metadata-only).

If you set neither, events from current versions of Claude Desktop, from the web, and from the mobile app carry only metadata. [Some older versions](#set-content-capture-on-a-device) of Claude Desktop send content.

Metadata includes `workspace.host_paths` and, on first-party deployments, `user.email`. Neither content capture setting controls these attributes. See [Security and privacy](#security-and-privacy).

### Set content capture for your organization

To choose content for your organization, select the **Content capture** checkboxes. You need a role that can change **Data and privacy** settings, such as Owner.

> [!NOTE]
>
> The **Content capture** checkboxes aren't available to every organization yet. If your organization's settings don't show them, [set content capture on each device](#set-content-capture-on-a-device).

1. Go to **Organization settings > Data and privacy**
2. Under **Monitoring**, open the item for Cowork, such as **Cowork and Cowork in the cloud**
3. Under **Content capture**, select a checkbox for each kind of content that you want your collector to receive
4. Save your settings

The table shows what each checkbox adds.

| Checkbox | What it adds | Matching `otlpContentCapture` category |
| - | - | - |
| **User prompts** | User prompt text. Selecting this checkbox also selects **Claude's responses**, and once saved, clearing it leaves **Claude's responses** selected. | `userPrompts` |
| **Claude's responses** | Model response text | `assistantResponses` |
| **Tool inputs** | The [`toolDetails` content](#security-and-privacy), such as the arguments a tool was called with | `toolDetails` |
| **Full model API traffic** | The request and response bodies of calls to the model. The bodies include prompts, responses, tool inputs, and tool results, whichever other checkboxes you select. | `rawApiBodies` |

Cowork sessions that run on the user's computer carry the **Full model API traffic** content, and so do some Cowork sessions that run in the cloud. Don't count on it being present or absent in the cloud. Chats don't carry it.

**Content capture** shows a **Set by admin** badge once your organization has a saved selection. With no saved selection, the `otlpContentCapture` key alone decides which content events carry for the Cowork sessions that [follow the key](#content-capture-settings-by-session-type).

### Set content capture on a device

To set the [`otlpContentCapture`](/docs/third-party/claude-desktop/configuration#otlpcontentcapture) key, deploy it with your device management tool to the [managed configuration location for each operating system](/docs/third-party/claude-desktop/configuration-format#how-keys-are-read). To list no content in the key, set `otlpContentCapture` to an empty list, written as the two characters `[]`. Claude Desktop reads an empty string as if the key weren't set. The key takes effect when Claude Desktop restarts.

The table shows what events carry on current versions of Claude Desktop, for a Cowork session that runs on the user's computer, when your organization has no saved [**Content capture**](#set-content-capture-for-your-organization) selection.

| `otlpContentCapture` on the device | Content that events carry |
| - | - |
| Not set | No content. Events carry metadata only |
| Set to a list of [categories](/docs/third-party/claude-desktop/telemetry-export#content-capture) | By default, the content in the listed categories, and model response text when `userPrompts` is listed |
| Set to an empty list, `[]` | No content. Events carry metadata only |

On first-party deployments, some older versions of Claude Desktop send user prompt text, model response text, and the [`toolDetails` content](#security-and-privacy) when the key isn't set.
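
When you audit the value deployed to devices, treat an empty string and an empty list as different states. The following sketch models that distinction, assuming the value is stored as a JSON array written as text. The function name is hypothetical and doesn't reflect how Claude Desktop is implemented.

```python
import json


def read_capture_key(raw):
    """Return None when the key counts as not set, or the set of listed categories."""
    if raw is None or raw == "":
        return None  # an empty string is read as if the key weren't set
    categories = json.loads(raw)  # assumed format: a JSON array as text
    if not isinstance(categories, list):
        raise ValueError("otlpContentCapture must be a list")
    return set(categories)


print(read_capture_key(""))                 # None
print(read_capture_key("[]"))               # set()
print(read_capture_key('["toolDetails"]'))  # {'toolDetails'}
```

The difference matters because `[]` is an explicit choice to send no content, while an unset key leaves the choice to your saved selection or to the version's default.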

### Content capture settings by session type

The table shows whether each kind of session follows the [**Content capture**](#set-content-capture-for-your-organization) checkboxes, the [`otlpContentCapture`](#set-content-capture-on-a-device) key, or both.

| Session | Settings that the session follows |
| - | - |
| Cowork session that runs on the user's computer | The checkboxes and the key |
| Cowork session that runs in the cloud and starts from Claude Desktop | The checkboxes, and the key when Claude Desktop sends the key's list as the session starts. A session that starts without the list follows the checkboxes alone. |
| Cowork session that runs in the cloud and starts on the web or in the mobile app | The checkboxes |
| Chat in the [unified Claude experience](https://support.claude.com/en/articles/16761823-claude-cowork-and-chat-are-one-claude) | The checkboxes. A chat can carry the content that you select from its first message. |
| Scheduled task that runs in the cloud | The checkboxes and not the key, for a run that starts its own session. With no saved selection, that run carries metadata only. A run that continues an existing session carries what that session carries. |
| Session on a [third-party deployment](/docs/third-party/claude-desktop/overview) | The key |

Sessions that run in the cloud, and chats, send events only to a collector that meets the [collector requirements for cloud sessions](#collector-requirements-for-cloud-sessions).

A session that follows both settings combines them as follows:

* **You set both**: events carry only the content that both settings include. For example, you select **User prompts** and **Tool inputs**, and a device's key lists only `toolDetails`. Cowork sessions that run on that device then carry tool inputs and no prompt text.
* **You set one**: events carry the content that this setting includes.

When your saved selection includes a kind of content, don't rely on the key alone to hold that content back from a session that runs in the cloud. Save a [selection](#set-content-capture-for-your-organization) that leaves it out.

A saved selection counts as set even when every checkbox is clear. If your settings show the checkboxes and your organization has [no saved selection](#set-content-capture-for-your-organization), you can save an empty one: go to **Organization settings > Data and privacy** and, under **Monitoring**, click the **Save with none selected** button. The button appears once your other changes are saved.

When you save a selection, include each category that your devices' keys list, or Cowork sessions from those devices carry less content than before. The key's `toolContent` category has no checkbox, so a saved selection leaves it out.
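
For a session that follows both settings, the rules in this section can be sketched as a set intersection. This is a simplified model for current versions of Claude Desktop, and the function name is hypothetical.

```python
def effective_capture(selection, key):
    """Model the captured categories. None means that a setting isn't set."""
    if selection is None and key is None:
        captured = set()  # neither setting: metadata only
    elif selection is None:
        captured = set(key)
    elif key is None:
        captured = set(selection)
    else:
        captured = set(selection) & set(key)  # both set: keep what both include

    # By default, captured prompts bring response text with them.
    if "userPrompts" in captured:
        captured.add("assistantResponses")
    return captured


# Selecting User prompts also selects Claude's responses.
saved = {"userPrompts", "assistantResponses", "toolDetails"}
print(sorted(effective_capture(saved, {"toolDetails"})))  # ['toolDetails']
print(sorted(effective_capture(saved, {"toolContent"})))  # []
```

The second call shows why `toolContent` drops out once a selection is saved: no checkbox can add it to the selection, so it can't be in the intersection.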

Each setting requires a minimum Claude Desktop version, and an earlier version ignores that setting:

* **The key, for a session that runs on the user's computer**: 1.15962.0
* **The key, for a session that runs in the cloud**: 1.22209.3
* **The checkboxes, for a session that runs on the user's computer**: 1.26832.0
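
To find devices that ignore a setting, compare each installed version against these minimums. The following sketch assumes versions are dot-separated integers with up to three parts. The names and labels are hypothetical.

```python
# Minimum versions from the list above; the labels are hypothetical.
MINIMUM_VERSIONS = {
    "key, local session": "1.15962.0",
    "key, cloud session": "1.22209.3",
    "checkboxes, local session": "1.26832.0",
}


def parse_version(version):
    """Turn '1.15962.0' into (1, 15962, 0), padding missing parts with zeros."""
    parts = [int(part) for part in version.split(".")]
    return tuple(parts + [0] * (3 - len(parts)))


def ignored_settings(installed):
    """Return the settings that the installed version is too old to follow."""
    return [
        label
        for label, minimum in MINIMUM_VERSIONS.items()
        if parse_version(installed) < parse_version(minimum)
    ]


print(ignored_settings("1.20000.0"))
# ['key, cloud session', 'checkboxes, local session']
```

Compare the parts as numbers. As plain strings, `1.9000.0` sorts after `1.15962.0` even though it is the earlier version.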

In the unified Claude experience, some chats, including Incognito chats, send no events, so don't rely on events as a record of chats. For that, use the [Compliance API](https://platform.claude.com/docs/en/manage-claude/compliance-api), which requires an Enterprise plan.

### When a content capture change takes effect

* **Content capture checkboxes, new chats and sessions**: Cowork sessions follow the selection that is saved at the time they start, and chats can follow it too. A Cowork session that runs on the user's computer reads your selection when it starts. If it can't read the selection, it carries no content.
* **Content capture checkboxes, chats and cloud sessions that already started**: a later save reaches a session or chat only after it next stops running, not while it stays in use. From then on it carries only content that your saved selection still includes. Clearing a checkbox removes that content, and selecting the checkbox again brings it back. To get content from a checkbox that was clear when a session or chat started, start a new one.
* **Content capture checkboxes, scheduled tasks in the cloud**: a save also applies to existing tasks, from the next run that starts its own session. If a user continues an earlier run's session, new events can carry content that you selected after that run. With **Full model API traffic** selected, those events can also carry the session's earlier prompts, responses, tool inputs, and tool results.
* **Content capture checkboxes, sessions on a user's computer that already started**: these sessions can keep the selection that they started with.
* **Clear**: the **Clear** button under **Monitoring** removes the collector settings and, if your settings show the checkboxes, your selection. New chats and new cloud sessions then send no events. New Cowork sessions on a user's computer stop sending events once Claude Desktop has loaded the change. Until then, they can still send events to the removed collector. Chats and cloud sessions that are already running can keep sending events, with content, until they stop running, even to a collector that you save in the meantime. Cowork sessions that already started on a user's computer can keep sending events to the removed collector.
* **Collector settings saved again after Clear**: until you save a selection again, a Cowork session in the cloud that started while a checkbox was selected can carry that content again, even though every checkbox is clear. Saving an empty selection with the **Save with none selected** button removes the content after the session next stops running.
* **`otlpContentCapture` key**: a change takes effect when Claude Desktop restarts. A change doesn't reach a Cowork session that already runs in the cloud.

### Send metadata only

To keep content out of events, use the [**Content capture**](#set-content-capture-for-your-organization) checkboxes and the [`otlpContentCapture`](#set-content-capture-on-a-device) key together:

* **Save an empty selection**: if your organization's settings show the checkboxes, go to **Organization settings > Data and privacy**, clear every **Content capture** checkbox, and save. If your organization has [no saved selection](#set-content-capture-for-your-organization) yet, click the **Save with none selected** button instead. New chats, and new Cowork sessions that [follow the checkboxes](#content-capture-settings-by-session-type), then carry no content. Chats and sessions that already started [can carry content for longer](#when-a-content-capture-change-takes-effect).
* **Set the key to `[]`**: deploy `otlpContentCapture` with the value `[]` to each device. Cowork sessions that run on that device then carry no content.
* **Update Claude Desktop**: keep each device on version 1.26832.0 or later, which follows both settings. Versions before 1.15962.0 ignore both settings and can send content.
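
After you apply these steps, you can spot-check what reaches your backend. The following sketch assumes each event is a flat dictionary of attributes. It skips an attribute that is absent, empty, or holds the `<REDACTED>` placeholder, which this page documents only for `response`. It checks four content attributes, not every one, so an empty result doesn't prove that events carry no content. The names are hypothetical.

```python
REDACTED = "<REDACTED>"

# A subset of the attributes that carry content; not a complete list.
CONTENT_ATTRIBUTES = ("prompt", "response", "tool_input", "classifier_category")


def find_content(events):
    """Return (session.id, attribute) pairs where content is present."""
    return [
        (event.get("session.id"), name)
        for event in events
        for name in CONTENT_ATTRIBUTES
        # Skip attributes that are absent, empty, or hold the placeholder.
        if event.get(name) not in (None, "", REDACTED)
    ]


# Hypothetical events.
events = [
    {"session.id": "s1", "response": REDACTED, "response_length": 120},
    {"session.id": "s2", "tool_input": '{"command": "ls"}'},
]
print(find_content(events))  # [('s2', 'tool_input')]
```

Reporting the `session.id` helps you tell whether a match comes from a session that started before the change.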

## Events

Cowork exports the following events to your OTel collector. Whether events include user prompt text, model response text, and tool inputs depends on your [content capture](#content-capture) settings.

The collector settings in [Setup](#setup) apply to these sessions:

* **Sessions on a user's computer**: every Cowork session that runs on a user's computer in Claude Desktop
* **Sessions in the cloud**: Cowork sessions that run in the cloud, and chats in the [unified Claude experience](https://support.claude.com/en/articles/16761823-claude-cowork-and-chat-are-one-claude), can also send events to the collector, if it meets the [collector requirements for cloud sessions](#collector-requirements-for-cloud-sessions). Under some compliance configurations, such as the HIPAA configuration, neither these sessions nor these chats send events.

The collector settings don't apply to Code tab sessions.

### Event correlation

When a user submits a prompt, Cowork may make multiple API calls and run several tools. The `prompt.id` attribute links all events back to the single prompt that triggered them.

| Attribute | Description |
| - | - |
| `prompt.id` | UUID v4 identifier linking all events produced while processing a single user prompt |
| `event.sequence` | Counter for ordering events that share an `event.timestamp` |

To trace all activity triggered by a single prompt, filter your events by a specific `prompt.id` value.

To order a session's events, sort by `event.timestamp` and use `event.sequence` to order events that share a timestamp. A session can stop running between prompts, for example when a task sits idle or Claude Desktop restarts. When the session resumes, it keeps its [`session.id`](#standard-attributes) and `event.sequence` starts over. A later event in the session can therefore carry a lower value than an earlier one, or repeat one.
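
The filtering and ordering rules can be sketched as follows, assuming each event is a flat dictionary of attributes. The function names and sample values are hypothetical.

```python
from datetime import datetime


def order_key(event):
    """Sort by timestamp first; use the sequence only to break ties."""
    # Python versions before 3.11 don't accept a trailing "Z".
    timestamp = datetime.fromisoformat(event["event.timestamp"].replace("Z", "+00:00"))
    return timestamp, int(event["event.sequence"])


def ordered_events(events, attribute, value):
    """Return the events where attribute equals value, in order."""
    return sorted((e for e in events if e.get(attribute) == value), key=order_key)


# Hypothetical session that resumed at 10:05, which reset event.sequence.
events = [
    {"session.id": "s1", "prompt.id": "p2",
     "event.timestamp": "2025-01-01T10:05:00.000Z", "event.sequence": 0},
    {"session.id": "s1", "prompt.id": "p1",
     "event.timestamp": "2025-01-01T10:00:00.000Z", "event.sequence": 8},
    {"session.id": "s1", "prompt.id": "p1",
     "event.timestamp": "2025-01-01T10:00:00.000Z", "event.sequence": 7},
]
print([e["event.sequence"] for e in ordered_events(events, "session.id", "s1")])  # [7, 8, 0]
print([e["event.sequence"] for e in ordered_events(events, "prompt.id", "p1")])   # [7, 8]
```

Sorting by `event.sequence` alone would put the event from the resumed session first, even though it happened last.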

On third-party deployments, you can also enable OpenTelemetry trace export with the [`otlpTracesEnabled`](/docs/third-party/claude-desktop/telemetry-export#traces-beta) setting (beta). When it is enabled, events emitted while a prompt is processed also carry `trace_id` and `span_id`. These attributes link the events to the session's trace spans for end-to-end correlation in your observability backend.

### Standard attributes

Events include these attributes:

| Attribute | Description |
| - | - |
| `session.id` | Unique session identifier |
| `organization.id` | Organization UUID |
| `user.account_uuid` | User's account UUID |
| `user.account_id` | Account ID in tagged format matching Anthropic admin APIs (for example, `user_01BWBeN28...`) |
| `user.id` | Anonymous device/installation identifier. The value [can change during a cloud session](#user-attributes-in-cloud-sessions). |
| `user.email` | User email. The attribute [can be absent in a cloud session](#user-attributes-in-cloud-sessions). |
| `workspace.host_paths` | Paths of the folders the user connected to the task (string array) |
| `terminal.type` | Terminal type (`non-interactive` for Cowork) |

> [!NOTE]
>
> The account attributes (`organization.id`, `user.account_uuid`, `user.account_id`, and `user.email`) appear on first-party deployments only. On [third-party deployments](/docs/third-party/claude-desktop/overview) these attributes are absent; instead, the export carries the signed-in user's identity as the `enduser.id` resource attribute, described under [User attribution](/docs/third-party/claude-desktop/telemetry-export#user-attribution). The `process.owner` resource attribute (the operating-system login name) is standard OpenTelemetry process metadata and is present on all deployments.

### User attributes in cloud sessions

In a session that runs in the cloud, `user.id` is a random value that isn't derived from the user's account or device. The value can change each time the session [stops running and resumes](#event-correlation), so one session's events can carry several `user.id` values.

`user.email` can be absent in a cloud session, for example when a scheduled task runs in the cloud. To group events from cloud sessions by user, use the [`user.account_uuid`](#standard-attributes) attribute.
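
The following sketch shows how the choice of attribute changes a count of active users, assuming each event is a flat dictionary of attributes. The function name and sample values are hypothetical.

```python
from collections import defaultdict


def sessions_by(events, attribute):
    """Map each value of attribute to the set of session IDs seen with it."""
    groups = defaultdict(set)
    for event in events:
        groups[event.get(attribute)].add(event["session.id"])
    return dict(groups)


# Hypothetical cloud session that resumed once and got a new user.id.
events = [
    {"session.id": "s1", "user.account_uuid": "account-a", "user.id": "random-1"},
    {"session.id": "s1", "user.account_uuid": "account-a", "user.id": "random-2"},
]
print(len(sessions_by(events, "user.id")))            # 2, which overcounts
print(len(sessions_by(events, "user.account_uuid")))  # 1
```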

### User prompt event

Logged when a user submits a prompt.

**Event name**: `user_prompt`

**Attributes**:

All [standard attributes](#standard-attributes), plus:

| Attribute | Description |
| - | - |
| `event.timestamp` | ISO 8601 timestamp |
| `event.sequence` | Counter for ordering events that share an `event.timestamp`, described under [Event correlation](#event-correlation) |
| `prompt_length` | Length of the prompt |
| `prompt` | Prompt content |

### Model response event

Logged when the model completes a response that includes text output. Requires Claude Desktop version 1.17377 or later.

Claude can also write to the user by calling a message tool, for example to show a code snippet in the middle of a task. If [model response text is captured](#content-capture), that message is logged as a separate event, with the text in `response` and a `tool_use_id` attribute. Otherwise the message has no model response event. The separate event requires Claude Desktop 18.19841.0 or later. For the names of the message tools, see [Assistant response event](https://code.claude.com/docs/en/monitoring-usage#assistant-response-event) in the Claude Code documentation.

**Event name**: `assistant_response`

**Attributes**:

All [standard attributes](#standard-attributes), plus:

| Attribute | Description |
| - | - |
| `event.timestamp` | ISO 8601 timestamp |
| `event.sequence` | Counter for ordering events that share an `event.timestamp`, described under [Event correlation](#event-correlation) |
| `model` | Model that produced the response |
| `request_id` | API request identifier |
| `response_length` | Length of the response |
| `response` | Model response text. Includes text output only; thinking content is excluded. Truncated to 60 KB. When model response capture is disabled, the value is the literal string `<REDACTED>`. |
| `tool_use_id` | Present when Claude sent the text by calling a message tool. The [tool result event](#tool-result-event) for that call has the same value. |

By default, model responses are captured when [content capture](#content-capture) includes `assistantResponses`, and also whenever user prompts are captured.
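
An `assistant_response` event can hold withheld text, ordinary response text, or text sent through a message tool. The following sketch tells these apart, assuming each event is a flat dictionary of attributes. The function name and labels are hypothetical.

```python
REDACTED = "<REDACTED>"


def response_kind(event):
    """Classify an assistant_response event with a hypothetical label."""
    if event.get("response") == REDACTED:
        return "withheld"  # model response capture is disabled
    if "tool_use_id" in event:
        return "message_tool"  # matches a tool_result event with the same ID
    return "text"


print(response_kind({"response": REDACTED}))                       # withheld
print(response_kind({"response": "Done.", "tool_use_id": "t1"}))   # message_tool
print(response_kind({"response": "Done."}))                        # text
```

Because message tool text has no event when response text isn't captured, counts of this event depend on your content capture settings.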

### Tool result event

Logged when a tool completes execution.

**Event name**: `tool_result`

**Attributes**:

All [standard attributes](#standard-attributes), plus:

| Attribute | Description |
| - | - |
| `event.timestamp` | ISO 8601 timestamp |
| `event.sequence` | Counter for ordering events that share an `event.timestamp`, described under [Event correlation](#event-correlation) |
| `tool_name` | Name of the tool. A tool from an MCP server, such as a connector, is recorded as the literal `mcp_tool`, unless it replaces a built-in tool such as `Bash` and takes that tool's name. |
| `tool_use_id` | Unique identifier for this tool call. To see how the call was approved, find the [tool decision event](#tool-decision-event) with the same value. |
| `success` | `"true"` or `"false"` |
| `duration_ms` | Execution time in milliseconds |
| `error` | Error message (if failed) |
| `tool_result_size_bytes` | Size of the tool result in bytes |
| `mcp_server_scope` | MCP server scope identifier (for MCP tools) |
| `tool_parameters` | JSON string containing tool-specific parameters, including `mcp_server_name` and `mcp_tool_name` for MCP tools. When [content capture](#content-capture) doesn't include `toolDetails`, this attribute, including those two names, can be absent. |
| `tool_input` | JSON-serialized tool arguments. Individual strings over 512 characters are truncated, and the entire string is limited to about 4K characters. Applies to all tools, including MCP tools. |
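
Two of these attributes need care when you parse them: `success` is a string, and MCP tools share the name `mcp_tool`. The following sketch handles both, assuming each event is a flat dictionary of attributes. The function names, the `server/tool` label format, and the sample values are hypothetical.

```python
import json


def succeeded(event):
    """Compare the string, because bool("false") is True in Python."""
    return event["success"] == "true"


def tool_label(event):
    """Return 'server/tool' for an MCP tool when both names are available."""
    if event["tool_name"] != "mcp_tool":
        return event["tool_name"]
    # tool_parameters can be absent when toolDetails isn't captured.
    parameters = json.loads(event.get("tool_parameters") or "{}")
    server = parameters.get("mcp_server_name")
    tool = parameters.get("mcp_tool_name")
    return f"{server}/{tool}" if server and tool else "mcp_tool"


event = {
    "tool_name": "mcp_tool",
    "success": "false",
    "tool_parameters": '{"mcp_server_name": "tickets", "mcp_tool_name": "search"}',
}
print(tool_label(event), succeeded(event))  # tickets/search False
```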

### API request event

Logged for each API request to Claude.

**Event name**: `api_request`

**Attributes**:

All [standard attributes](#standard-attributes), plus:

| Attribute | Description |
| - | - |
| `event.timestamp` | ISO 8601 timestamp |
| `event.sequence` | Counter for ordering events that share an `event.timestamp`, described under [Event correlation](#event-correlation) |
| `model` | Model used (e.g., `claude-sonnet-5`) |
| `cost_usd` | Estimated cost in USD |
| `duration_ms` | Request duration in milliseconds |
| `input_tokens` | Number of input tokens |
| `output_tokens` | Number of output tokens |
| `cache_read_tokens` | Number of tokens read from cache |
| `cache_creation_tokens` | Number of tokens used for cache creation |
| `cache_creation_5m_tokens` | Portion of `cache_creation_tokens` written with a 5-minute cache lifetime |
| `cache_creation_1h_tokens` | Portion of `cache_creation_tokens` written with a 1-hour cache lifetime |
| `speed` | `"fast"` or `"normal"` |

Claude Desktop 3.1623.0 and later send `cache_creation_5m_tokens` and `cache_creation_1h_tokens`. Both are `0` when the API response doesn't report the split, even when `cache_creation_tokens` is above zero. If your deployment uses an [LLM gateway](/docs/third-party/claude-desktop/gateway), confirm that the gateway returns the `cache_creation` object in each response's `usage`.
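
To check whether your events report the split, you can sort `api_request` events into three cases. The following sketch assumes each event is a flat dictionary of attributes and that earlier versions omit both attributes. The function name and labels are hypothetical.

```python
def cache_split_status(event):
    """Describe whether an api_request event reports the cache lifetime split."""
    if "cache_creation_5m_tokens" not in event:
        return "not sent"  # assumed: a version before 3.1623.0
    total = int(event["cache_creation_tokens"])
    split = int(event["cache_creation_5m_tokens"]) + int(event["cache_creation_1h_tokens"])
    if total > 0 and split == 0:
        return "not reported"  # the API response didn't include the split
    return "ok"


event = {
    "cache_creation_tokens": 900,
    "cache_creation_5m_tokens": 0,
    "cache_creation_1h_tokens": 0,
}
print(cache_split_status(event))  # not reported
```

If most events behind a gateway fall into the `not reported` case, the gateway's handling of `usage` is a reasonable place to look first.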

### API error event

Logged when an API request to Claude fails.

**Event name**: `api_error`

**Attributes**:

All [standard attributes](#standard-attributes), plus:

| Attribute | Description |
| - | - |
| `event.timestamp` | ISO 8601 timestamp |
| `event.sequence` | Counter for ordering events that share an `event.timestamp`, described under [Event correlation](#event-correlation) |
| `model` | Model used |
| `error` | Error message |
| `status_code` | HTTP status code as a string, or `"undefined"` for non-HTTP errors |
| `duration_ms` | Request duration in milliseconds |
| `attempt` | Attempt number (for retried requests) |
| `speed` | `"fast"` or `"normal"` |
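
Because `status_code` is a string that can be `"undefined"`, check it before you convert it to a number. The following sketch groups `api_error` events by status class, assuming each event is a flat dictionary of attributes. The function names and labels are hypothetical.

```python
from collections import Counter


def status_class(event):
    """Return a label such as '4xx', or 'non-http' when there is no HTTP status."""
    status = event["status_code"]
    return f"{int(status) // 100}xx" if status.isdigit() else "non-http"


def count_errors(events):
    """Count api_error events per status class."""
    return Counter(status_class(event) for event in events)


errors = [{"status_code": "429"}, {"status_code": "500"}, {"status_code": "undefined"}]
print(dict(count_errors(errors)))  # {'4xx': 1, '5xx': 1, 'non-http': 1}
```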

### Tool decision event

Logged when a tool permission decision is made.

**Event name**: `tool_decision`

**Attributes**:

All [standard attributes](#standard-attributes), plus:

| Attribute | Description |
| - | - |
| `event.timestamp` | ISO 8601 timestamp |
| `event.sequence` | Counter for ordering events that share an `event.timestamp`, described under [Event correlation](#event-correlation) |
| `tool_name` | Name of the tool. A tool from an MCP server, such as a connector, is recorded as the literal `mcp_tool`, unless it replaces a built-in tool such as `Bash` and takes that tool's name. |
| `tool_use_id` | Unique identifier for this tool call. A [tool result event](#tool-result-event) for the same call has the same value. |
| `tool_source` | `"builtin"` for a built-in tool, or `"mcp"` or `"sdk_host_builtin_mcp"` for a tool from an MCP server |
| `decision` | Either `"accept"` or `"reject"` |
| `source` | Decision source. One of `"config"`, `"hook"`, `"user_permanent"`, `"user_temporary"`, `"user_abort"`, or `"user_reject"` |
| `permission_mode` | [Permission mode](https://code.claude.com/docs/en/permission-modes) active when the call's permission check began, such as `"default"` for **Manually approve**, `"auto"` for **Automatically approve**, or `"bypassPermissions"` for **Skip all approvals** |
| `classifier_verdict` | The [Auto mode](https://code.claude.com/docs/en/permission-modes#eliminate-prompts-with-auto-mode) classifier's verdict on the call, or why Cowork denies the call when the classifier gives no verdict |
| `classifier_category` | Built-in rule that the classifier names when it blocks the call, such as `"data_exfiltration"`. Sent when [content capture](#content-capture) includes `toolDetails`. |
| `request_id` | API request identifier of the model response that contained this tool call. Absent when that response has no request ID, or when no model response contained the call. |
| `tool_parameters` | JSON string containing tool-specific parameters, including `mcp_server_name` and `mcp_tool_name` for MCP tools. When [content capture](#content-capture) doesn't include `toolDetails`, this attribute, including those two names, can be absent. |

Cowork shows Auto mode as **Automatically approve**. An event has `classifier_verdict` when the Auto mode classifier decides the call, or when Cowork denies the call because the classifier gives no verdict. An event with `classifier_verdict` reports `source` as `"config"`. The attribute takes one of these values:

* `"allow"`: the classifier approves the call
* `"block"`: the classifier blocks the call. A check that fails partway through can also end as `"block"`.
* `"no_verdict"`: the classifier's check runs but gives no usable verdict, so Cowork denies the call
* `"unavailable"`: the check can't run or can't finish, for example because the request to the classifier fails, so Cowork denies the call

For what each `source` and `classifier_verdict` value covers, and for the Auto mode calls that have no `classifier_verdict`, see [Tool decision event](https://code.claude.com/docs/en/monitoring-usage#tool-decision-event) in the Claude Code documentation. Cowork tasks follow what that section says for Agent SDK sessions.

Claude Desktop 3.1623.0 and later send `permission_mode`, `classifier_verdict`, and `classifier_category`. Claude Desktop 4.16336.0 and later send `request_id`.
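
Since every event with `classifier_verdict` reports `source` as `"config"`, grouping rejections by `source` alone hides why the classifier path denied a call. The following sketch prefers the verdict when it is present and joins results to decisions by `tool_use_id`. It assumes each event is a flat dictionary of attributes. The function names, label format, and sample values are hypothetical.

```python
from collections import Counter


def decision_reason(decision):
    """Prefer the classifier verdict, because source is 'config' in that case."""
    verdict = decision.get("classifier_verdict")
    return f"classifier:{verdict}" if verdict else decision["source"]


def rejection_counts(decisions):
    """Count rejected calls per reason."""
    return Counter(decision_reason(d) for d in decisions if d["decision"] == "reject")


def approval_reasons(results, decisions):
    """Map each tool_result's tool_use_id to its decision reason, or None."""
    reasons = {d["tool_use_id"]: decision_reason(d) for d in decisions}
    return {r["tool_use_id"]: reasons.get(r["tool_use_id"]) for r in results}


decisions = [
    {"tool_use_id": "t1", "decision": "accept", "source": "config", "classifier_verdict": "allow"},
    {"tool_use_id": "t2", "decision": "reject", "source": "config", "classifier_verdict": "unavailable"},
    {"tool_use_id": "t3", "decision": "reject", "source": "user_reject"},
]
print(dict(rejection_counts(decisions)))
# {'classifier:unavailable': 1, 'user_reject': 1}
print(approval_reasons([{"tool_use_id": "t1"}], decisions))
# {'t1': 'classifier:allow'}
```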

## Event analysis

The exported events support a range of analyses:

**Tool usage patterns**: Analyze tool result events to identify most frequently used tools, success rates, average execution times, and error patterns.

**Cost monitoring**: Track `cost_usd` from API request events to understand usage trends across users and teams. Group by `user.account_uuid` or `organization.id` for per-user or per-team breakdowns.

**Performance monitoring**: Track API request durations and tool execution times to identify performance bottlenecks.

> [!NOTE]
>
> Cost values from events are approximations. For official billing data, refer to your billing dashboard.
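
The cost and tool usage analyses can be sketched as simple aggregations. The sketch assumes each event is a flat dictionary of attributes with its event name under an `event.name` key, which may differ in your backend. The function names and sample values are hypothetical.

```python
from collections import defaultdict


def cost_by_user(events):
    """Sum the estimated cost of api_request events per account."""
    totals = defaultdict(float)
    for event in events:
        if event["event.name"] == "api_request":  # assumed key for the event name
            totals[event["user.account_uuid"]] += float(event["cost_usd"])
    return dict(totals)


def tool_stats(events):
    """Return call count, success rate, and mean duration per tool."""
    calls = defaultdict(list)
    for event in events:
        if event["event.name"] == "tool_result":
            calls[event["tool_name"]].append(event)
    return {
        name: {
            "calls": len(group),
            "success_rate": sum(e["success"] == "true" for e in group) / len(group),
            "mean_ms": sum(float(e["duration_ms"]) for e in group) / len(group),
        }
        for name, group in calls.items()
    }


events = [
    {"event.name": "api_request", "user.account_uuid": "account-a", "cost_usd": 0.25},
    {"event.name": "api_request", "user.account_uuid": "account-a", "cost_usd": 0.5},
    {"event.name": "tool_result", "tool_name": "Bash", "success": "true", "duration_ms": 100},
    {"event.name": "tool_result", "tool_name": "Bash", "success": "false", "duration_ms": 300},
]
print(cost_by_user(events))  # {'account-a': 0.75}
print(tool_stats(events))
# {'Bash': {'calls': 2, 'success_rate': 0.5, 'mean_ms': 200.0}}
```

In production, the same groupings usually run as queries in your logs backend.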

## Backend considerations

Your choice of logs backend determines the types of analyses you can perform:

* **Log aggregation systems** (e.g., Elasticsearch, Loki): Full-text search and log analysis
* **Columnar stores** (e.g., ClickHouse): Structured event analysis and complex queries
* **Observability platforms** (e.g., Honeycomb, Datadog): Advanced querying, visualization, and alerting

## Service information

Events are exported with the following resource attributes. All of them appear on every deployment except `enduser.id`.

| Attribute | Description |
| - | - |
| `service.name` | `cowork` |
| `service.version` | Claude app version |
| `host.arch` | Host architecture (e.g., `arm64`) |
| `os.type` | Operating system type (e.g., `darwin`) |
| `os.version` | Operating system version string |
| `enduser.id` | The signed-in user's identity, on third-party deployments only. Controlled by the [`endUserAttribution`](/docs/third-party/claude-desktop/configuration#enduserattribution) setting; see [User attribution](/docs/third-party/claude-desktop/telemetry-export#user-attribution). |
| `process.owner` | Operating-system login name |

## Security and privacy

* Events are exported only when an admin configures the OTLP endpoint
* You choose which content events carry with your [content capture](#content-capture) settings. The [full category list](/docs/third-party/claude-desktop/telemetry#content-capture) has two more categories, `rawApiBodies` and `toolContent`, in addition to these three:
  * `userPrompts`: user prompt text
  * `assistantResponses`: model response text
  * `toolDetails`: the arguments a tool was called with, in `tool_input` and `tool_parameters`, such as shell commands, file paths, URLs, and search patterns. It also covers the text of a failed tool's error message, in `error` on the [tool result event](#tool-result-event), and the classifier's rule name in `classifier_category` on the [tool decision event](#tool-decision-event)
* On Claude Desktop version 1.17377 or later, events that carry user prompt text also carry model response text by default, even when content capture doesn't include `assistantResponses`
* With neither content capture setting, current versions of Claude Desktop send metadata only. To keep content out of events, follow [Send metadata only](#send-metadata-only)
* Metadata includes `workspace.host_paths`, the paths of the folders a user connects to a task. Neither content capture setting controls this attribute, so events carry the paths even when the `otlpContentCapture` key is `[]`. If folder names can be sensitive, configure your telemetry backend to filter or redact it
* On first-party deployments, `user.email` is included in event attributes, so configure your telemetry backend to filter or redact it if this is a concern
* On third-party deployments, `user.email` is absent; the export identifies users with the `enduser.id` resource attribute, controlled by the [`endUserAttribution`](/docs/third-party/claude-desktop/configuration#enduserattribution) setting
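
One way to handle these two metadata attributes is to transform events before they are stored. The following sketch drops the folder paths and replaces the email with a keyed hash (HMAC-SHA256), which is one possible technique and not a Cowork feature. It assumes each event is a flat dictionary of attributes. The function name and the `user.email_hmac` attribute are hypothetical.

```python
import hashlib
import hmac


def redact(event, secret):
    """Return a copy without host paths and with the email pseudonymized."""
    clean = dict(event)  # leave the input event unchanged
    clean.pop("workspace.host_paths", None)
    email = clean.pop("user.email", None)  # can be absent
    if email is not None:
        # Hypothetical attribute: the same email and secret give the same value.
        clean["user.email_hmac"] = hmac.new(
            secret, email.lower().encode("utf-8"), hashlib.sha256
        ).hexdigest()
    return clean


event = {
    "session.id": "s1",
    "user.email": "user@example.com",
    "workspace.host_paths": ["/projects/example"],
}
print(sorted(redact(event, b"example-secret")))  # ['session.id', 'user.email_hmac']
```

A keyed hash keeps per-user grouping possible, and unlike a plain hash it can't be matched against a list of known addresses without the secret. If you don't need that grouping, drop the attribute instead.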