# Claude Cowork and chat in one conversation
Source: https://claude.com/docs/cowork/overview

Use chat and Cowork in one conversation: give Claude multi-step tasks, create files, connect apps, and choose how much Claude checks with you.

In the unified Claude experience, chat and Claude Cowork share a single conversation, so you don't have to choose between them before beginning a task. Claude can answer a quick question, as it does in chat, or take on more complex, multi-step work such as research, reports, spreadsheets, and presentations, and return that work to you as finished files you can edit.

The unified Claude experience is available on [Pro, Max, and Ultra plans](https://claude.com/pricing) on [web](https://claude.ai), [desktop](https://claude.com/download), and [mobile](https://claude.com/download), and on [Team](https://support.claude.com/en/articles/9266767-what-is-the-team-plan) and [Enterprise](https://support.claude.com/en/articles/9797531-what-is-the-enterprise-plan) plans where **Chat and Cowork unified** is turned on.

> [!NOTE]
>
> These cases are covered on other pages:
>
> * **Using Chat and Cowork as separate options**: see [Get started with Cowork (Legacy)](/docs/cowork/get-started-legacy)
> * **Enabling unified Claude for a Team organization**: see [Set up and manage the new unified Claude experience for your Team organization](https://support.claude.com/en/articles/18342806-set-up-and-manage-the-new-unified-claude-experience-for-your-team-organization)
> * **Enabling unified Claude for an Enterprise organization**: see [Set up and manage the new unified Claude experience for your Enterprise organization](https://support.claude.com/en/articles/17444462-set-up-and-manage-the-new-unified-claude-experience-for-your-enterprise-organization)
> * **Using Claude Desktop on a third-party platform**: see [Unified Claude in Claude Desktop on 3P](/docs/third-party/claude-desktop/unified-claude)

## How to tell whether you have unified Claude

Open Claude and look at the message box. If it shows separate **Chat** and **Cowork** options, the unified experience hasn't been enabled for your account yet. Even accounts on the same plan can differ, and on Enterprise plans, access can also depend on your role. On Team and Enterprise plans, ask an [Owner](https://support.claude.com/en/articles/9267276-roles-and-permissions) whether **Chat and Cowork unified** is turned on for you.

Until you have the unified experience, keep using chat and Cowork separately. See [Get started with Cowork (Legacy)](/docs/cowork/get-started-legacy) to start a Cowork session, or [Manage Cowork on Team and Enterprise plans (Legacy)](/docs/cowork/team-enterprise-legacy) if you manage an organization.

> [!NOTE]
>
> Organizations that use zero data retention (ZDR) can't have the unified experience enabled. For organizations that use [customer-managed encryption keys (CMEK)](https://support.claude.com/en/articles/15505325-what-are-customer-managed-encryption-keys-cmek), the unified experience is off until an Owner or Primary Owner turns it on. On February 1, 2027, it turns on by default unless an Owner or Primary Owner selects **Keep disabled** in [**Organization settings > Capabilities**](https://claude.ai/admin-settings/capabilities) before then. This date doesn't apply to organizations that also use a HIPAA-ready configuration or ZDR. If your organization has enabled HIPAA, see [Unified Claude coverage for HIPAA customers](https://support.claude.com/en/articles/17318731-unified-claude-coverage-for-hipaa-customers).
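
The CMEK rules in the note combine several conditions, so it can help to see them in order. This is a minimal sketch of one reading of those rules, not a Claude API. The function and parameter names are hypothetical, and the sketch leaves out organizations that use a HIPAA-ready configuration.

```python
from datetime import date

# The date on which the default changes for CMEK organizations.
DEFAULT_ON_DATE = date(2027, 2, 1)


def unified_on_for_cmek_org(
    today: date,
    owner_turned_on: bool = False,
    keep_disabled: bool = False,
    uses_zdr: bool = False,
) -> bool:
    """Hypothetical helper: is unified Claude on for an organization using CMEK?"""
    if uses_zdr:
        return False  # ZDR organizations can't have it enabled.
    if owner_turned_on:
        return True
    if keep_disabled:
        return False  # The automatic switch doesn't happen in this case.
    return today >= DEFAULT_ON_DATE


print(unified_on_for_cmek_org(date(2027, 1, 31)))  # False
print(unified_on_for_cmek_org(date(2027, 2, 1)))  # True
print(unified_on_for_cmek_org(date(2027, 2, 1), keep_disabled=True))  # False
```

The ZDR check comes first because it overrides every other setting.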

On Pro, Max, and Ultra plans, there's nothing to turn on. Your chats, tasks, projects, and settings come with you when your account moves to the unified experience. Once it moves, you can't switch back to separate **Chat** and **Cowork** options on these plans.

## Write your request

Open Claude and describe what you need in the message box. Include these details in your request:

* **Your desired outcome**: what you want to end up with, like "a one-page summary" or "a spreadsheet with a tab for each region"
* **The format**: how you want the result delivered, like a Word document, a slide deck, or a message you can paste into Slack
* **Inputs Claude will need**: the files, links, or apps Claude should work from
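
If you send similar requests often, a small template can make sure all three details are there. This is a minimal sketch that builds text for you to paste into the message box. The function name, the labels, and the file names are hypothetical, and Claude doesn't require this layout.

```python
def build_request(outcome: str, fmt: str, inputs: list[str]) -> str:
    """Hypothetical helper: join the three details into one message."""
    lines = [f"Outcome: {outcome}", f"Format: {fmt}", "Inputs:"]
    lines += [f"- {item}" for item in inputs]  # One bullet per file, link, or app.
    return "\n".join(lines)


request = build_request(
    outcome="a one-page summary",
    fmt="a Word document",
    inputs=["notes.txt", "sales.xlsx"],  # Hypothetical file names.
)
print(request)
# Outcome: a one-page summary
# Format: a Word document
# Inputs:
# - notes.txt
# - sales.xlsx
```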

## Tasks you can give Claude

Describe the outcome you want in a conversation, and Claude uses the tools that the work needs.

### Give Claude a multi-step task

Give Claude a task and it works through the steps on its own, such as searching the web, reading your files, running code, and putting the results together. You don't need to break the work into steps, and you can have several tasks running at the same time.

For example, you can attach your notes and ask "Go through these five interview notes and pull out the top themes, with a quote for each." Claude reads all five and replies with a list of themes, each backed by a quote from the notes.

### Leave a task running

More involved tasks keep running in the cloud if you close your laptop or leave the page. Come back when the task is done, and the result is in the conversation. Tasks that require files or apps on your computer need [Claude Desktop](https://claude.com/download) to remain open.

For example, you can ask "Research the top project management tools for small teams and write up a comparison. I'll check back later." Claude keeps researching after you leave, and the written comparison is in the conversation when you return.

### Create files to download

Claude can create documents, spreadsheets with working formulas, and presentations you can open in PowerPoint. The files appear alongside the conversation, where you can download them or ask Claude for changes. See [Create and edit files with Claude](https://support.claude.com/en/articles/12111783-create-and-edit-files-with-claude) for the file types Claude can create.

For example, you can ask "Turn this analysis into a 10-slide PowerPoint deck I can present on Monday." Claude builds the slides from your analysis and gives you a file to open in PowerPoint.

### Create designs, decks, and docs to share

Claude can build charts, diagrams, and [interactive visuals](https://support.claude.com/en/articles/13979539) in the conversation. You can also ask for a design, deck, or doc to share with others:

* [**Claude Design**](https://support.claude.com/en/articles/14604416-get-started-with-claude-design): visuals, mockups, prototypes, and one-pagers
* **Claude Slides**: presentations you can edit and present in Claude, or export to PowerPoint or PDF
* [**Claude Docs**](https://support.claude.com/en/articles/16923645-get-started-with-claude-docs): documents you write with Claude and your team in real time

Edit the result yourself or tell Claude what to change, then share it by link or export it. See [What are artifacts and how do I use them?](https://support.claude.com/en/articles/17153992-what-are-artifacts-and-how-do-i-use-them) for how to edit and export each type.

For example, you can ask "Make a one-page visual summary of this launch plan." Claude lays out the plan on a single page for you to review before you share it.

### Use the apps you've connected

Apps you've connected, such as [Google Drive](/docs/connectors/google/drive), [Gmail](/docs/connectors/google/gmail), [Microsoft 365](/docs/connectors/microsoft/365), or [Slack](/docs/connectors/slack), are available to Claude during a task, so it can look up the files and messages it needs. Connect apps in [**Customize > Connectors**](https://claude.ai/customize/connectors), or in **Plugins** or **Explore** if your sidebar shows one of those instead. See [Get started with connectors](/docs/connectors/getting-started) for the steps to connect or disconnect an app.

For example, once Google Drive is connected, you can ask "Find last quarter's board deck in my Drive and summarize its main points." Claude searches your Drive for the deck and replies with the summary.

### Work on the web and on your computer

Claude can work with your files, browser, and apps in these ways:

* **Files and folders**: in Claude Desktop, give Claude access to a folder on your computer so it can read, organize, and create files there. See [Use Cowork on web, desktop, and mobile](/docs/cowork/surfaces) for where tasks run.
* **Browsing**: Claude can open sites, read pages, click, and fill in forms, using the browser built into Claude Desktop or your own Chrome browser through [Claude in Chrome](https://support.claude.com/en/articles/12012173-get-started-with-claude-in-chrome). See [Use the built-in browser](/docs/cowork/built-in-browser) for how to browse from the desktop app.
* **Computer use**: on Pro, Max, and Ultra plans, Claude can use apps on your computer directly by clicking, typing, and navigating your screen. On Team and Enterprise plans, computer use is in beta for some organizations and works once an Owner turns it on. See [Let Claude use your computer in Cowork](https://support.claude.com/en/articles/14128542) for the setup steps.

> [!NOTE]
>
> Local files, the built-in browser, and computer use are available to Claude only while Claude Desktop is open. By default, Claude asks before permanently deleting files in folders you've connected. That protection doesn't cover computer use or the files a task keeps for itself, in the cloud or on your computer.

For example, once Claude has access to the folder, you can ask "Organize my Downloads folder by file type and date." Claude sorts the files on your computer, so you see the result in the folder itself.
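
"By file type and date" can mean several folder layouts, so it's worth saying which one you want. This sketch previews one possible layout without moving anything. It isn't the method Claude uses. The function names are hypothetical, and grouping by extension and then by month of last modification is an assumption.

```python
from datetime import datetime
from pathlib import Path, PurePosixPath


def destination(name: str, modified: datetime) -> PurePosixPath:
    """Hypothetical helper: map a file to <extension>/<year-month>/<name>."""
    # Assumption: the extension stands in for the file type.
    ext = PurePosixPath(name).suffix.lower().lstrip(".") or "no-extension"
    return PurePosixPath(ext, modified.strftime("%Y-%m"), name)


def plan_moves(folder: Path) -> list[tuple[Path, Path]]:
    """Hypothetical helper: list (source, target) pairs without moving files."""
    plan = []
    for path in sorted(folder.iterdir()):
        if path.is_file():  # Skip subfolders.
            modified = datetime.fromtimestamp(path.stat().st_mtime)
            plan.append((path, folder / destination(path.name, modified)))
    return plan


print(destination("Report.PDF", datetime(2026, 3, 14)))  # pdf/2026-03/Report.PDF
```

Calling `plan_moves(Path.home() / "Downloads")` returns the proposed moves so you can check the layout first.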

### Schedule recurring work

Ask Claude to run a task on a schedule. Scheduled tasks can run in the cloud, so they keep going when your computer is off. To edit one on the web or in Claude Desktop, select **Scheduled** (in the left sidebar or under **Explore**) or go to [claude.ai/scheduled-task](https://claude.ai/scheduled-task), then open the task. See [Schedule recurring tasks](/docs/cowork/scheduled-tasks) for how to create and manage them.

For example, once Slack is connected, you can ask "Every weekday at 8 AM, summarize new messages in my team's Slack channels." Claude runs the task each weekday morning and writes a new summary each time.
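
To see when "every weekday at 8 AM" next fires, here's a minimal sketch of the calculation. It isn't Claude's scheduler. The function name is hypothetical, and it assumes weekdays are Monday through Friday in a single local time zone.

```python
from datetime import datetime, time, timedelta


def next_weekday_run(after: datetime, at: time = time(8, 0)) -> datetime:
    """Hypothetical helper: first weekday run strictly later than `after`."""
    candidate = datetime.combine(after.date(), at)
    if candidate <= after:
        candidate += timedelta(days=1)  # Today's run time has already passed.
    # Assumption: Saturday (5) and Sunday (6) are skipped.
    while candidate.weekday() >= 5:
        candidate += timedelta(days=1)
    return candidate


# March 1, 2024 is a Friday, so after 9 AM the next run is on Monday.
print(next_weekday_run(datetime(2024, 3, 1, 9, 0)))  # 2024-03-04 08:00:00
```

In standard cron notation, the same schedule is written `0 8 * * 1-5`.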

### Follow a task from your phone

A task you start on web or desktop also shows up in Claude Mobile for [iOS](https://support.claude.com/en/articles/9266462-install-claude-for-ios) and [Android](https://support.claude.com/en/articles/9612887-install-claude-for-android), so you can check its progress, answer questions from Claude, and redirect the work. You can also start a task from your phone, and Claude keeps working in the cloud.

### Add skills and plugins

You can tailor Claude to your work in these ways:

* **Skills**: write down how you like a task done, and Claude follows those steps whenever the task comes up. See [Skills](/docs/skills/overview) for more information about finding and using skills, and [Create custom skills](/docs/skills/how-to) to write your own.
* **Plugins**: add plugins that bundle skills and connectors for your role. See [Plugins](/docs/plugins/overview) for more information about installing and using plugins, and [Create a plugin with Claude](/docs/plugins/create-with-claude) to build your own.

Use a skill for steps that apply to one kind of task, such as formatting a weekly report. For preferences that should apply to every conversation, such as tone, use **Instructions for Claude** instead. See [Find features and settings that moved in unified Claude](#find-features-and-settings-that-moved-in-unified-claude) for where to set them.

You manage connectors, skills, and plugins from [**Customize**](https://claude.ai/customize) in the sidebar, or from **Plugins** or **Explore** if your sidebar shows one of those instead. Cowork loads the ones enabled for your claude.ai account and syncs them when a session starts. It doesn't read the [Claude Code](https://code.claude.com/docs/en/skills) CLI's `~/.claude` directory on your machine. To use a skill or plugin that exists only in `~/.claude`, add it in [**Customize**](https://claude.ai/customize), **Plugins**, or **Explore**.
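
To find skills that exist only on your machine, you can compare the local directory with the skills enabled on your account. This is a minimal sketch, assuming each local skill is stored as `~/.claude/skills/<name>/SKILL.md`. The function names and skill names are hypothetical, and you copy the enabled names by hand from your account.

```python
from pathlib import Path


def local_skill_names(claude_dir: Path) -> set[str]:
    """Hypothetical helper: names of folders that contain a SKILL.md file."""
    # Assumption: skills are stored as skills/<name>/SKILL.md.
    return {p.parent.name for p in (claude_dir / "skills").glob("*/SKILL.md")}


def local_only(local: set[str], enabled: set[str]) -> list[str]:
    """Hypothetical helper: local skills that aren't enabled on the account."""
    return sorted(local - enabled)


# Hypothetical names, copied by hand from the skills enabled on your account.
enabled_on_account = {"weekly-report"}

for name in local_only(local_skill_names(Path.home() / ".claude"), enabled_on_account):
    print(f"Only on this machine: {name}")
```

The comparison matches by name, so a skill saved under a different name on your account still shows up in the list.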

## Choose how much Claude checks with you

**Permission mode** controls when Claude asks you before it acts. To change it on web or desktop, click **Manual** or **Auto** at the bottom of the message box. On iOS and Android, tap **+**, then **Permission**, which may be under **More**. Choose one of these modes:

* **Auto**: Claude keeps working without stopping to ask about each step, and automated safety checks run before it takes most actions. Connector tools set to **Needs approval** can run without asking unless a check flags the action. Auto can be the default on Pro, Max, Ultra, and Team plans, so check the setting before you start.
* **Manual**: Claude asks before using new tools or opening new sites. Connector tools you've set to **Always allow** can still run without asking. Manual is the default on Enterprise plans, except in the Cowork side panel in Chrome.

In Cowork, the mobile apps, and admin settings, these modes are named **Automatically approve** and **Manually approve**.

> [!NOTE]
>
> On Team and Enterprise plans, an admin can turn off Auto for your organization. When Auto is off, you can't choose it.

You can change the setting at any time, and you can stop or redirect Claude while it works. The setting applies to the whole conversation. If you last chose Manual in a browser or app, new conversations there keep starting in Manual. If you haven't chosen a mode, new conversations start in the default.

For work with real consequences, like sending messages on your behalf or changing important files, watch the task and review what Claude does. See [Use Cowork safely](/docs/cowork/safety) for more information about the risks and how to reduce them.
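
The mode a new conversation starts in depends on your last choice, the default, and your admin's setting. This is a minimal sketch of how those fit together, not Claude's implementation. The function and parameter names are hypothetical, and the sketch covers only a last choice of Manual or no choice yet.

```python
def starting_mode(
    default: str,
    last_chose_manual: bool = False,
    auto_allowed: bool = True,
) -> str:
    """Hypothetical helper: the mode a new conversation starts in."""
    if not auto_allowed:
        return "Manual"  # An admin turned off Auto, so it can't be chosen.
    if last_chose_manual:
        return "Manual"  # Manual carries over in the same browser or app.
    # No choice yet uses the default.
    return default


print(starting_mode(default="Auto"))  # Auto
print(starting_mode(default="Auto", last_chose_manual=True))  # Manual
print(starting_mode(default="Auto", auto_allowed=False))  # Manual
```

The default is a parameter because it varies by plan.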

You can also set a connector tool to **Always ask** on the connector's **Permissions** tab. Once this setting is enabled, Claude is built to ask before each use of the tool. Not every account has this option, and on Team and Enterprise plans, your organization's settings come first. See [Have Claude always ask before using a connector tool](/docs/cowork/safety#have-claude-always-ask-before-using-a-connector-tool) for the steps and exceptions.
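
Whether Claude asks before using a connector tool depends on both the permission mode and the tool's own setting. This is a simplified sketch of that interaction, not Claude's implementation, and it leaves out organization settings and exceptions, such as tools that a connector marks as destructive. The function and parameter names are hypothetical.

```python
def asks_before_tool(mode: str, tool_setting: str, flagged: bool = False) -> bool:
    """Hypothetical helper: does Claude ask before using a connector tool?"""
    if tool_setting == "Always ask":
        return True  # Asks before each use, whichever mode is selected.
    if tool_setting == "Blocked":
        return False  # Denied in both modes.
    if tool_setting == "Always allow":
        return False  # Runs without asking in both modes.
    if mode == "Auto":
        # "Needs approval" runs without asking unless a check flags the action.
        return flagged
    # Manual mode asks before a "Needs approval" tool.
    return True


print(asks_before_tool("Auto", "Needs approval"))  # False
print(asks_before_tool("Auto", "Needs approval", flagged=True))  # True
print(asks_before_tool("Manual", "Always allow"))  # False
print(asks_before_tool("Auto", "Always ask"))  # True
```

The first call shows why **Needs approval** alone doesn't guarantee a prompt in Auto.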

## Find features and settings that moved in unified Claude

Cowork's features are available from any conversation, subject to the [limits of the unified Claude experience](#limits-of-the-unified-claude-experience). If you used Cowork before, your connectors, skills, artifacts, and files also carry over. Your Cowork tasks open as they did before, so you can continue them.

> [!NOTE]
>
> On Enterprise plans, tasks that ran on your computer need the **Cowork** setting on for your role and your organization. If your admin turns **Cowork** off for your role or your organization, those tasks open read-only.

Look for your work and settings in these places:

* **Chats and Cowork tasks**: together in [**Recents**](https://claude.ai/chats)
* [**Projects**](https://support.claude.com/en/articles/9517075-what-are-projects): these work in every conversation. When a project moves from your computer to your Claude account, a copy of its memory goes too, if memory is on. See [Local projects moved to your Claude account](https://support.claude.com/en/articles/14116274-organize-your-tasks-with-projects-in-claude-cowork#h_6a11f1ee1d) for what stays on your computer.
* [**Memory**](https://support.claude.com/en/articles/11817273-use-claude-s-chat-search-and-memory-to-build-on-previous-context): Claude uses memory from your chats in the tasks it works on for you. Memory from Cowork tasks that ran only on your computer stays with those tasks.
* **Instructions**: set preferences that apply to every conversation in **Instructions for Claude**, under **Settings > Your Claude**. Cowork's **Global instructions** are part of this setting, so check that your instructions are what you want.
* **Web search**: Claude searches the web when it helps, and there's no toggle to turn on. On Team and Enterprise plans, an Owner can turn web search off for your organization.
* [**Research**](https://support.claude.com/en/articles/11088861-use-research-on-claude): type `/deep-research` in the message box, or click the **+** button below the message box and choose **Research**
* **Files**: in Claude Desktop, the folder Cowork saved its work to is still there. Look for **Storage folder** in **Settings**. Folders you gave Cowork access to are listed under **Trusted folders**.
* **Model picker and Code tab**: in the same places as before

## Usage limits in unified Claude

Everything you do with Claude counts toward your plan's usage limits. Longer tasks that search the web, run code, or create files generally use more of your limit than a quick question. While accounts are moving to the unified experience, usage may be measured slightly differently for accounts that have it and accounts that don't.

Check your usage in [**Settings > Usage**](https://claude.ai/settings/usage), and see [Usage limit best practices](https://support.claude.com/en/articles/9797557) for ways to use less. If you manage an organization, see [Monitoring](/docs/cowork/monitoring) to export Cowork activity, or [View usage analytics](https://support.claude.com/en/articles/12883420-view-usage-analytics-for-team-and-enterprise-plans) for usage across your members.

## Limits of the unified Claude experience

These features work differently or aren't available in the unified experience:

* **Add from GitHub** isn't supported.
* **Branching** a conversation from an earlier point isn't available.
* [**Incognito chats**](https://support.claude.com/en/articles/12260368-use-incognito-chats) still work, but Claude can't create files or run code in them.
* **Search** covers your chats and new conversations, but not older Cowork tasks. You can still find older tasks by name in [**Recents**](https://claude.ai/chats), or in **Library** if you have the new look.
* **Dispatch** has been retired. Learn more in [What happened to Dispatch in Claude Cowork](https://support.claude.com/en/articles/13947068).

## Next steps

* [Get started with connectors](/docs/connectors/getting-started): connect your first app
* [Skills](/docs/skills/overview): find and turn on skills
* [Plugins](/docs/plugins/overview): install a plugin for your role
* [Use Cowork safely](/docs/cowork/safety): review the risks before you give Claude access to files or apps