# Use Cowork on web, desktop, and mobile
Source: https://claude.com/docs/cowork/surfaces

Start a Cowork task on one device and pick it up on another, and check which features work on desktop, web, and mobile.

With Claude, you can move between devices and pick up your work where you left off. For example, you can start a Cowork task on your phone and finish it at your desk. Because your conversations and files are saved to your Claude account, they're available in a browser, Claude Desktop, and the mobile app.

## Where you can use Cowork

Cowork is available on [Pro, Max, Ultra, Team, and Enterprise plans](https://claude.com/pricing). If your message box has no separate **Chat** and **Cowork** options, the [two are combined](/docs/cowork/overview) and this page applies to every conversation. You can use Cowork in these places:

* **Claude Desktop for macOS, Windows, and Linux (beta)**: [download or update the app](https://claude.com/download).
* **Web and mobile**: go to [claude.ai](https://claude.ai), or open the Claude app for iOS or Android.
* **Claude in Chrome side panel**: click the Claude icon in your toolbar. On Enterprise plans, an owner needs to enable Claude in Chrome and Cowork in the cloud. Check [Claude in Chrome admin controls](https://support.claude.com/en/articles/13065128) for the steps.

> [!NOTE]
>
> **Legacy:** If your message box shows **Chat** and **Cowork**, Cowork on web and mobile is in beta on Team plans. On Enterprise plans, an owner needs to turn on **Cowork in the cloud** first.

## Start a task

You can describe your task in any conversation. It starts as a chat and moves to the cloud when the task needs to run code or work with files.

> [!NOTE]
>
> **Legacy:** If your message box shows **Chat** and **Cowork**, select **Cowork** first. The Chrome side panel skips this step.

To have a conversation without using or adding to your memory, turn off **Memory** in the **+** menu before you start.

## Switch devices during a task

You don't need to stop a task to switch devices:

1. Start a task on any device.
2. Open the same conversation on another device to check progress, answer questions, or redirect the work.
3. Pick up the finished output wherever you are.

For example, ask about a dashboard in the Chrome side panel, then open the conversation on desktop to work with the downloaded files. When a task finishes or needs your input, you get a notification on your phone.

## Compare devices

| Feature | Desktop | Web | Mobile |
| - | - | - | - |
| Start, steer, and review tasks | ✅ | ✅ | ✅ |
| Resume a conversation from another device | ✅ | ✅ | ✅ |
| Connectors | ✅ | ✅ | ✅ |
| Skills and plugins | ✅ | ✅ | ✅ |
| Preview files Claude creates | ✅ | ✅ | ✅ |
| Scheduled tasks | ✅ | ✅ | ✅ |
| Projects | ✅ | ✅ | ✅ |
| Live artifacts (created before August 19, 2026) | ✅ | | |
| Artifacts (created August 19, 2026 or later) | ✅ | ✅ | ✅ |
| Local file access | ✅ | ✅\* | ✅\* |
| Browser use | ✅ | ✅\* | ✅\* |
| Computer use | ✅ | ✅\* | ✅\* |

\*Works through Claude Desktop, which has to be open on your computer. Claude in Chrome can work with the app closed.

> [!NOTE]
>
> This table covers tasks that run in the cloud. A task that stayed on your computer shows a banner saying it runs only there, so keep working on it in Claude Desktop.
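
To see how the asterisks play out for a cloud task, here's a minimal Python sketch of a few rows from the table. It isn't a Claude API: `FEATURES`, `works_on`, and the cell labels are hypothetical names, and it assumes an empty cell means the feature isn't supported on that device.

```python
DEVICES = ("desktop", "web", "mobile")

# Hypothetical encoding of some table rows, in DEVICES order.
# "relay" marks an asterisked cell. Assumption: "no" marks an empty cell.
FEATURES = {
    "connectors": ("yes", "yes", "yes"),
    "live artifacts": ("yes", "no", "no"),
    "local file access": ("yes", "relay", "relay"),
    "browser use": ("yes", "relay", "relay"),
    "computer use": ("yes", "relay", "relay"),
}


def works_on(feature: str, device: str, desktop_open: bool,
             using_chrome: bool = False) -> bool:
    """Hypothetical helper: does the table allow this feature right now?"""
    cell = FEATURES[feature][DEVICES.index(device)]
    if cell == "relay":
        # Needs Claude Desktop open, except browsing with Claude in Chrome.
        return desktop_open or (feature == "browser use" and using_chrome)
    return cell == "yes"


print(works_on("local file access", "mobile", desktop_open=False))  # False
print(works_on("browser use", "web", False, using_chrome=True))     # True
```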

These features have limits the table doesn't show:

* **Computer use**: works on macOS and Windows, not Linux, and is available on Pro, Max, and Ultra plans. On Team and Enterprise plans, it's in beta and works once an owner turns it on, but it isn't available to every organization on those plans. Check [Let Claude use your computer in Cowork](https://support.claude.com/en/articles/14128542) for setup.
* **Projects**: if you created a project from a folder on your computer, it moves to your Claude account automatically. The files themselves aren't uploaded. Check [Organize your tasks with projects in Claude Cowork](https://support.claude.com/en/articles/14116274) for what moves.
* **Artifacts**: check [Use live artifacts in Claude Cowork](https://support.claude.com/en/articles/14729249) for how the older live artifacts work.
* [**Incognito chats**](https://support.claude.com/en/articles/12260368-use-incognito-chats): if you have the unified Claude experience, where chat and Cowork are combined, Claude can't create files or run code in incognito chats.

> [!NOTE]
>
> **Legacy:** If your message box shows **Chat** and **Cowork**, two limits apply on Team and Enterprise plans. A project tied to a local folder supports Cowork sessions on desktop only, and computer use doesn't work in tasks started with the **Cowork** option.
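
Computer use depends on your operating system, your plan, and how the task started, so it can help to read those limits as one check. This is a rough sketch, not how Claude decides: `computer_use_available` and its parameters are hypothetical, and it assumes `owner_enabled` stays `False` for organizations that don't have the feature.

```python
def computer_use_available(plan: str, os_name: str,
                           owner_enabled: bool = False,
                           legacy_cowork_task: bool = False) -> bool:
    """Hypothetical helper that combines the computer use limits."""
    if os_name not in {"macos", "windows"}:
        return False  # Linux isn't supported
    if plan in {"pro", "max", "ultra"}:
        return True
    if plan in {"team", "enterprise"}:
        # Assumption: owner_enabled is False if the organization lacks the beta.
        # Tasks started with the legacy Cowork option are excluded.
        return owner_enabled and not legacy_cowork_task
    return False


print(computer_use_available("pro", "linux"))                        # False
print(computer_use_available("team", "macos", owner_enabled=True))   # True
```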

## What needs Claude Desktop open

Cloud tasks you've started can keep running when you close your laptop, but Claude needs the desktop app open to use anything on your computer:

* **Local files**: Claude reads and writes files in folders you've connected on your computer. A session in the cloud reaches these files only while the desktop app is open, only for folders you've connected, and with the permissions you've already set.
* **Local connectors**: these need the app open, and so do plugins that use them.
* **Browser use**: the built-in browser needs the app open, but Claude in Chrome can work without it. Check [Use the built-in browser](/docs/cowork/built-in-browser) for how to choose.
* **Computer use**: Claude clicks, types, and navigates your screen directly.

If the app is closed, the task keeps running but can't reach your local files.
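
Local file access has three conditions: the app is open, the folder is connected, and your permissions allow the action. The sketch below shows one way to picture them together. `can_access` and the example paths are hypothetical.

```python
import posixpath
from pathlib import PurePosixPath


def can_access(path: str, permitted: bool, app_open: bool, connected: set) -> bool:
    """Hypothetical helper: can a cloud session reach this local file?"""
    if not app_open or not permitted:
        return False
    # Collapse ".." so a path can't step outside a connected folder.
    target = PurePosixPath(posixpath.normpath(path))
    return any(PurePosixPath(folder) in target.parents for folder in connected)


connected = {"/home/me/reports"}  # hypothetical folder

print(can_access("/home/me/reports/q3.csv", True, True, connected))   # True
print(can_access("/home/me/reports/q3.csv", True, False, connected))  # False
```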

## Tasks that stayed on your computer

Where chat and Cowork are combined, tasks you start in a conversation run in the cloud on every device. On Pro, Max, and Ultra plans, there's no setting to choose where a task runs. Earlier tasks that ran on your computer stay there so you can finish them. On Enterprise plans, these tasks open read-only if an admin turns off Cowork for your role or organization. To save a transcript before that happens, type `/export` in the task.

Your folders stay on your computer. Claude reaches only the folders you've connected, through the desktop app, and only while the app is open. Computer use, desktop extensions, and local MCP servers aren't limited to those folders.

When a task running in the cloud needs one of your files, Claude fetches a copy of just that file. On Pro, Max, and Ultra plans, deleting a session also deletes the copies Claude fetched, per our [data retention practices](https://privacy.claude.com/en/articles/10023548-how-long-do-you-store-my-data). On those plans, the **Help improve our AI models** setting in [**Settings > Privacy**](https://claude.ai/settings/data-privacy-controls) controls whether your conversations are used to improve Claude.
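
As a mental model for fetched copies on Pro, Max, and Ultra plans, the toy class below copies one file at a time and drops its copies when the session is deleted, while the originals stay put. `CloudSession` and the file names are hypothetical, and the sketch ignores retention timing.

```python
class CloudSession:
    """Hypothetical model of a cloud session and the files it fetches."""

    def __init__(self, local_folder: dict):
        self.local_folder = local_folder  # stands in for a connected folder
        self.copies = {}                  # copies held in the cloud

    def fetch(self, name: str) -> str:
        # Copy only the requested file, not the whole folder.
        self.copies[name] = self.local_folder[name]
        return self.copies[name]

    def delete(self) -> None:
        # Fetched copies are deleted too, per the data retention practices.
        self.copies.clear()


folder = {"plan.md": "draft", "budget.csv": "1,2,3"}  # hypothetical files
session = CloudSession(folder)
session.fetch("plan.md")
fetched = sorted(session.copies)
print(fetched)         # ['plan.md']
session.delete()
print(session.copies)  # {}
print(sorted(folder))  # ['budget.csv', 'plan.md']
```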

For new tasks that run only on your computer, use Claude Code in the desktop app. To bring a Cowork task with you:

1. Open the task and select **Download task data**.
2. Unzip the download and open the folder in Claude Code.
3. Run `/port-task-data` to pick up with your context.
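
If you'd rather script the unzip step, a minimal sketch with Python's standard `zipfile` module could look like this. The helper `unpack_task_data`, the archive name `task-data.zip`, and its contents are placeholders, so use the name of the file you actually downloaded.

```python
import tempfile
import zipfile
from pathlib import Path


def unpack_task_data(archive: Path, destination: Path) -> list:
    """Hypothetical helper: extract the download and list what it contained."""
    destination.mkdir(parents=True, exist_ok=True)
    with zipfile.ZipFile(archive) as zf:
        zf.extractall(destination)
        return sorted(zf.namelist())


# Demo with a stand-in archive. Its name and contents are assumptions.
with tempfile.TemporaryDirectory() as tmp:
    archive = Path(tmp) / "task-data.zip"
    with zipfile.ZipFile(archive, "w") as zf:
        zf.writestr("example.txt", "placeholder")
    names = unpack_task_data(archive, Path(tmp) / "task-data")
    extracted = (Path(tmp) / "task-data" / "example.txt").read_text()
    print(names)  # ['example.txt']
```

The `destination` folder is the one you'd open in Claude Code before running `/port-task-data`.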

If the Claude Desktop home shows a card about these tasks, you can keep a copy of everything by selecting **Export Cowork data**.

> [!NOTE]
>
> **Legacy:** On Team and Enterprise plans with separate **Chat** and **Cowork** options, sessions can run in the cloud or on a member's computer. Check [Manage Cowork on Team and Enterprise plans (Legacy)](/docs/cowork/team-enterprise-legacy) for the settings.

## Next steps

* Check [Use Cowork safely](/docs/cowork/safety) to limit what Claude can reach.
* Check [Schedule recurring tasks](/docs/cowork/scheduled-tasks) to run work with no device online.