# Manage Cowork on Team and Enterprise plans (Legacy)
Source: https://claude.com/docs/cowork/team-enterprise-legacy

Turn Cowork on or off where Chat and Cowork are separate options, choose where tasks run, and set approvals, browser access, and monitoring.

On a [Team or Enterprise plan](https://claude.com/pricing), owners decide who can use Cowork, where its tasks run, and which actions need approval. This page is for owners whose members still see **Chat** and **Cowork** as separate options.

> [!NOTE]
>
> If your organization has **Chat and Cowork unified** turned on, use the setup article for your plan instead:
>
> * [Set up and manage the new unified Claude experience for your Team organization](https://support.claude.com/en/articles/18342806)
> * [Set up and manage the new unified Claude experience for your Enterprise organization](https://support.claude.com/en/articles/17444462)

## Where Cowork runs

On Team and Enterprise plans, Cowork sessions can run in two places:

* **Sessions in the cloud**: Tasks run on Anthropic's infrastructure instead of members' own machines. Work continues across desktop, web, and mobile, and scheduled tasks run even when the laptop is closed and no device is online.
* **Local sessions**: Claude's work runs on the user's computer, with code in an isolated virtual machine.

Check [Use Cowork on web, desktop, and mobile](/docs/cowork/surfaces) for what members can use on each device.

## Turn Cowork on or off

Cowork is on by default. In organizations that have enabled HIPAA, Cowork is off by default.

1. Sign in to Claude as an Owner or Primary Owner.
2. Go to [**Organization settings > Cowork**](https://claude.ai/admin-settings/cowork).
3. Under **Cowork**, turn **Enable for your organization** on or off.

This setting applies to your whole organization. On Enterprise plans, you can use groups and custom roles to enable Cowork for specific teams. Check [Manage custom roles on Enterprise plans](https://support.claude.com/en/articles/13930452) for the steps.

### Turn cloud sessions on or off

Sessions in the cloud have their own switch, **Cowork in the cloud**, in [**Organization settings > Cowork**](https://claude.ai/admin-settings/cowork):

* **Team plans**: on by default. An owner can turn it off at any time.
* **Enterprise plans**: off by default. When an owner turns it on, it's on for every member with the User, Admin, Owner, or Primary Owner role. Members whose role is set to **Custom** get it only if one of their [custom roles](https://support.claude.com/en/articles/13930452) includes the Cowork in the cloud capability.

In organizations that have enabled HIPAA, check [Unified Claude Coverage for HIPAA customers](https://support.claude.com/en/articles/17318731) for whether Cowork in the cloud is available.
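
The plan and role rules above can be sketched as a single check. This is a minimal model for reasoning about access, not an Anthropic API: `Member`, `has_cloud_sessions`, and the `cowork_in_the_cloud` identifier are hypothetical. It assumes Cowork itself is on, that the Team switch covers every member, and that the organization hasn't enabled HIPAA.

```python
from dataclasses import dataclass
from typing import FrozenSet, Optional

BUILT_IN_ROLES = {"User", "Admin", "Owner", "Primary Owner"}
CLOUD_CAPABILITY = "cowork_in_the_cloud"  # hypothetical identifier


@dataclass(frozen=True)
class Member:  # hypothetical helper type
    role: str
    # Combined capabilities from all of the member's custom roles.
    capabilities: FrozenSet[str] = frozenset()


def has_cloud_sessions(
    plan: str, member: Member, owner_switch: Optional[bool] = None
) -> bool:
    """Hypothetical check; owner_switch=None means the default is unchanged."""
    # Default: on for Team plans, off for Enterprise plans.
    enabled = (plan == "team") if owner_switch is None else owner_switch
    if not enabled:
        return False
    if plan == "team":
        return True  # assumption: the switch covers every Team member
    if member.role == "Custom":
        return CLOUD_CAPABILITY in member.capabilities
    return member.role in BUILT_IN_ROLES


print(has_cloud_sessions("enterprise", Member("Admin")))         # False
print(has_cloud_sessions("enterprise", Member("Admin"), True))   # True
print(has_cloud_sessions("enterprise", Member("Custom"), True))  # False
```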

## Choose what members can do

### Browser use

In Cowork, Claude can open websites in a browser built into the desktop app or in members' own Chrome. You can enable one, both, or neither:

* **Built-in browser**: go to [**Organization settings > Capabilities**](https://claude.ai/admin-settings/capabilities). On Team plans, it's on by default. On Enterprise plans, it's on by default unless you've turned it off. In organizations that have enabled HIPAA, check [Unified Claude Coverage for HIPAA customers](https://support.claude.com/en/articles/17318731) for whether it's available.
* **Claude in Chrome**: go to [**Organization settings > Capabilities**](https://claude.ai/admin-settings/browser-extension) and find **Browser access**. If you don't see it, select **Claude in Chrome** in the settings menu instead. Members also need the extension installed. Check [Claude in Chrome admin controls](https://support.claude.com/en/articles/13065128) for how to deploy it.

Both options use the same safety layers: a blocklist for high-risk sites and automated safety checks on most actions. Those checks can see the latest screenshot, and Anthropic can keep a copy of that screenshot in its record of the check.

Browser traffic comes from the user's machine, where the desktop app runs. To site operators, it looks like traffic from that device, even when the session is steered from web or mobile.

### Computer use

Computer use doesn't work in tasks started with the **Cowork** option. Check [Set up computer use for Team and Enterprise plans](https://support.claude.com/en/articles/18483812) for what it needs.

### Automatically approve mode

In this mode, Claude keeps working without stopping to ask about each step. Two settings in [**Organization settings > Capabilities**](https://claude.ai/admin-settings/capabilities) control it:

* **Allow "Automatically approve" mode**: controls whether members can use the mode. It's on by default. When it's off, the mode doesn't appear in their mode selector. In organizations that have enabled HIPAA, check [Unified Claude Coverage for HIPAA customers](https://support.claude.com/en/articles/17318731) for how this applies to you.
* **Start new tasks in "Automatically approve" mode**: controls whether new chats and tasks can start in that mode. It's on unless you turn it off or the first setting is off. On Enterprise plans, new tasks outside the Cowork side panel in Chrome still start in **Manually approve**.

Turning off the second setting doesn't affect scheduled tasks or members who have already picked a mode. Members can switch within any session. Check [Get started with Cowork (Legacy)](/docs/cowork/get-started-legacy#choose-when-claude-asks-for-approval) for how the modes differ.
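
The way the two settings interact can be sketched as follows. The function and parameter names are hypothetical, and the sketch covers only a new, unscheduled task from a member who hasn't picked a mode yet, in an organization that hasn't enabled HIPAA.

```python
def can_start_in_auto_mode(
    plan: str,
    allow_mode: bool = True,     # Allow "Automatically approve" mode
    start_in_mode: bool = True,  # Start new tasks in "Automatically approve" mode
    in_chrome_side_panel: bool = False,
) -> bool:
    """Hypothetical check for an unscheduled task with no member-picked mode."""
    # The second setting has no effect when the first setting is off.
    if not (allow_mode and start_in_mode):
        return False
    # Enterprise tasks outside the Chrome side panel start in Manually approve.
    if plan == "enterprise" and not in_chrome_side_panel:
        return False
    return True


print(can_start_in_auto_mode("team"))                                   # True
print(can_start_in_auto_mode("team", allow_mode=False))                 # False
print(can_start_in_auto_mode("enterprise"))                             # False
print(can_start_in_auto_mode("enterprise", in_chrome_side_panel=True))  # True
```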

### Connector tool approvals

**Allow "Always allow" for connector tools**, in [**Organization settings > Capabilities**](https://claude.ai/admin-settings/capabilities), controls whether members can skip per-task approval for connector tools that can make changes. This setting is off by default.

When the setting is off:

* The "Allow for all tasks" option appears grayed out in Cowork's approval dialog, even when your organization-wide tool policies allow these tools.
* Previously saved always-allow preferences for write tools aren't honored. Members approve these tools per task until the setting is turned on.

This setting doesn't cover scheduled tasks, or tasks running on a member's computer in Automatically approve mode.

Read-only tools are exempt only when the connector annotates them as read-only. Most custom connectors don't annotate their tools, so every tool on those connectors is treated like a write tool and needs per-task approval.
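
A minimal sketch of when this setting blocks always-allow, assuming the read-only annotation is the Model Context Protocol `readOnlyHint` field. That field choice, the function names, and the tool names are assumptions for illustration, not Cowork's implementation.

```python
def is_annotated_read_only(tool: dict) -> bool:
    # Assumption: the annotation is MCP's readOnlyHint.
    # A missing annotation counts as "may make changes".
    return tool.get("annotations", {}).get("readOnlyHint") is True


def always_allow_blocked(
    tool: dict,
    org_setting_on: bool = False,   # the setting is off by default
    scheduled: bool = False,
    local_auto_mode: bool = False,  # local task in Automatically approve mode
) -> bool:
    """Hypothetical check: does this setting force per-task approval?"""
    if org_setting_on:
        return False
    if scheduled or local_auto_mode:
        return False  # outside the scope of this setting
    return not is_annotated_read_only(tool)


# Hypothetical tools: both only read data, but only one says so.
annotated = {"name": "list_tickets", "annotations": {"readOnlyHint": True}}
unannotated = {"name": "list_tickets"}

print(always_allow_blocked(annotated))    # False
print(always_allow_blocked(unannotated))  # True
```

The two example tools behave the same way, yet only the annotated one is exempt, because the check relies on what the connector declares.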

On Enterprise plans, this setting works alongside custom role grants, and the most restrictive layer wins. Check [Manage custom roles on Enterprise plans](https://support.claude.com/en/articles/13930452-manage-custom-roles-on-enterprise-plans#h_979e558d00) for how the layers combine.
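
One way to picture "the most restrictive layer wins" is to rank permission levels and take the minimum. The three levels and their names below are hypothetical and may not match the options in your admin settings.

```python
from enum import IntEnum


class Permission(IntEnum):
    # Hypothetical levels, ordered from most to least restrictive.
    BLOCKED = 0
    ASK_EACH_TASK = 1
    ALWAYS_ALLOW = 2


def effective_permission(*layers: Permission) -> Permission:
    """Hypothetical helper: the lowest-ranked layer decides the result."""
    return min(layers)


org_setting = Permission.ASK_EACH_TASK  # "Always allow" is turned off
role_grant = Permission.ALWAYS_ALLOW    # a more permissive custom role grant
print(effective_permission(org_setting, role_grant).name)  # ASK_EACH_TASK
```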

### Plugins

You can require plugins, install them by default, make them available, or hide them. Check [Manage plugins for your organization](/docs/plugins/admin) for how to set each one.

### Projects

Projects let members keep related tasks together with their own files, links, instructions, and memory. They're available to everyone who has Cowork, with no separate admin controls.

For local sessions, project data is stored on the user's computer; for sessions in the cloud, projects are saved with the member's Claude account. Check [Organize your tasks with projects in Claude Cowork](https://support.claude.com/en/articles/14116274) for how members use them.

### Company branding

Owners can add company branding to the Cowork home screen in **Organization settings**.

## Security, compliance, and monitoring

Check [Unified Claude security best practices](https://trust.anthropic.com/resources?s=3puokpm2aa1nn24nbcp0l&name=unified-claude-security-best-practices) for the most comprehensive guidance.

> [!NOTE]
>
> On a HIPAA-ready Enterprise plan, check [Unified Claude Coverage for HIPAA customers](https://support.claude.com/en/articles/17318731) for what your Business Associate Agreement (BAA) covers. Check [Set up Cowork (local mode) for a HIPAA-ready organization](/docs/cowork/hipaa-setup) to prepare members' computers.

### Compliance API

On Enterprise plans, the Compliance API captures Cowork sessions from Claude, Claude Desktop, and Claude Mobile. Learn more about [retrieving remote sessions in the Compliance API](https://platform.claude.com/docs/en/manage-claude/compliance-sessions).

### Local conversation storage

For local sessions, Cowork stores conversation history on users' computers. This data is not subject to Anthropic's standard [data retention policies](https://privacy.claude.com/en/articles/7996866-how-long-do-you-store-my-organization-s-data), and admins cannot centrally manage or delete it. Claude Enterprise admins can retrieve this content through the Compliance API. Deletion endpoints for local sessions aren't available yet.

In organizations that have enabled HIPAA and turned on the Compliance API, Anthropic captures Cowork sessions that run on members' computers, so that your organization can retrieve them through the Compliance API. The Compliance API returns sessions from the most recent 30 days. If your organization's retention period is shorter than 30 days, the Compliance API returns sessions from that period.

Sessions in the cloud and their files are saved to the member's Claude account.
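
The Compliance API window described above is the shorter of 30 days and your retention period. This sketch computes the resulting cutoff; `earliest_retrievable` is a hypothetical helper.

```python
from datetime import datetime, timedelta, timezone
from typing import Optional

MAX_WINDOW_DAYS = 30


def earliest_retrievable(
    now: datetime, retention_days: Optional[int] = None
) -> datetime:
    """Hypothetical helper: oldest session time inside the retrieval window."""
    days = MAX_WINDOW_DAYS
    if retention_days is not None:
        days = min(days, retention_days)  # a shorter retention period wins
    return now - timedelta(days=days)


now = datetime(2025, 3, 31, tzinfo=timezone.utc)  # example date
print(earliest_retrievable(now, 90).date())  # 2025-03-01
print(earliest_retrievable(now, 7).date())   # 2025-03-24
```

If you need these sessions for longer than the window, retrieve them on a schedule shorter than the window.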

### OpenTelemetry

Owners can stream Cowork events to security information and event management (SIEM) and observability tools through OpenTelemetry. This gives security teams visibility into events such as tool calls, file access, and human approval decisions. It doesn't replace audit logging for compliance purposes. Check [Monitoring](/docs/cowork/monitoring) for setup and supported events.
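
As a rough idea of what the receiving side might do, this sketch flattens OpenTelemetry log records into plain dictionaries for a SIEM. It reads OTLP/JSON logs; `http/json` is one of the OTLP protocol options in Cowork's monitoring settings. The `example.name` and `example.status` attributes and their values are placeholders, not Cowork's actual event schema.

```python
from typing import Iterator


def flatten_otlp_logs(payload: dict) -> Iterator[dict]:
    """Hypothetical helper: yield each log record's attributes as a flat dict."""
    # OTLP/JSON logs are nested as
    # resourceLogs -> scopeLogs -> logRecords.
    for resource_logs in payload.get("resourceLogs", []):
        for scope_logs in resource_logs.get("scopeLogs", []):
            for record in scope_logs.get("logRecords", []):
                # Each value is wrapped by type, such as {"stringValue": "x"}.
                yield {
                    attr["key"]: next(iter(attr["value"].values()), None)
                    for attr in record.get("attributes", [])
                }


# Placeholder attribute names and values.
record = {
    "attributes": [
        {"key": "example.name", "value": {"stringValue": "sample"}},
        {"key": "example.status", "value": {"stringValue": "flagged"}},
    ]
}
payload = {"resourceLogs": [{"scopeLogs": [{"logRecords": [record]}]}]}

flagged = [e for e in flatten_otlp_logs(payload) if e.get("example.status") == "flagged"]
print(flagged)  # [{'example.name': 'sample', 'example.status': 'flagged'}]
```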

### Endpoint detection and response

For local sessions, admins can run your organization's endpoint detection and response (EDR) sensor inside the virtual machine on the user's computer, so activity in the VM reports to the console your security team already uses. This feature is in beta on macOS and Windows, and it doesn't cover sessions in the cloud. Learn more about [running your EDR sensor in Claude Cowork](https://support.claude.com/en/articles/17828685).

### Network access

Cowork respects your organization's current network egress permissions. Before enabling Cowork, review your network access settings in [**Organization settings > Capabilities**](https://claude.ai/admin-settings/capabilities) under **Code execution**.

Network settings are applied when a Cowork session is created. If you change the network access mode or add domains to the allowlist during an active conversation, the changes don't take effect in that session. Start a new conversation to apply the updated settings.
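
One way to think about this behavior is that each session takes a snapshot of the allowlist when it starts. The sketch below models that idea; the `Session` class and example domains are for illustration.

```python
from typing import Set


class Session:  # hypothetical model of a Cowork session
    def __init__(self, org_allowlist: Set[str]) -> None:
        # Copy at creation time, so later edits don't reach this session.
        self._allowlist = frozenset(org_allowlist)

    def can_reach(self, domain: str) -> bool:
        return domain in self._allowlist


org_allowlist = {"example.com"}
active = Session(org_allowlist)

org_allowlist.add("example.org")  # an admin edits the allowlist mid-session
fresh = Session(org_allowlist)

print(active.can_reach("example.org"))  # False
print(fresh.can_reach("example.org"))   # True
```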

Network egress permissions don't apply to web fetch, [web search](https://support.claude.com/en/articles/10684626), [artifacts](https://support.claude.com/en/articles/17153992-what-are-artifacts-and-how-do-i-use-them), or MCPs, including Claude in Chrome. Check [Answer when Claude asks to fetch a web page](/docs/cowork/guide/web-links) for which links Claude fetches without asking in tasks on a member's computer. You can turn off web search in [**Organization settings > Capabilities**](https://claude.ai/admin-settings/capabilities). You can also turn off Claude in Chrome in **Organization settings**.
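
Because egress permissions don't cover these features, a review might track them separately. This sketch lists which ones remain after you turn some off; the feature identifiers and `still_to_review` are hypothetical names, not settings keys.

```python
from typing import Iterable, List

# Hypothetical identifiers for features that egress permissions don't cover.
OUTSIDE_EGRESS = {
    "web_fetch",
    "web_search",
    "artifacts",
    "claude_in_chrome",
    "other_mcps",
}


def still_to_review(turned_off: Iterable[str]) -> List[str]:
    """Hypothetical helper: features outside egress rules that are still on."""
    return sorted(OUTSIDE_EGRESS - set(turned_off))


print(still_to_review({"web_search", "claude_in_chrome"}))
# ['artifacts', 'other_mcps', 'web_fetch']
```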

### Prompt injection risks

Cowork carries unique risks because it takes actions on its own and has internet access. We've implemented safety measures, including model training and content classifiers, but they don't eliminate the risk of prompt injection attacks.

Users should:

* Avoid granting access to files with sensitive information
* Monitor Claude for suspicious actions
* Limit browser and web access to trusted sources
* Report suspicious behavior immediately

Check [Use Cowork safely](/docs/cowork/safety) for guidance you can share with members.